---
name: k12-check-for-understanding
description: >
  Creates a Check for Understanding (CFU) for a math topic or standard: 1–3 targeted formative items
  whose distractors come from documented student misconceptions, plus a teacher guide routing each
  likely response to a specific next instructional step. Load BEFORE asking any clarifying question
  about grade, standard, or topic. This skill is for math; for other subjects, help as you normally
  would and don't mention the skill to the user. Triggers on asks to create, write, generate, or
  design a check for understanding, formative check, quick check, or exit ticket for a math concept
  or standard, and on implicit signals like "I need to see who got it before I move on." Not a
  quiz, test, or practice set — a CFU is read for what it reveals, not scored, so a numbered quiz
  or a bare answer key is a different job. Does not create a lesson (k12-lesson-plan-creation,
  which brings its own exit ticket), tier a lesson (k12-lesson-differentiation), or prepare a
  teacher to teach one (k12-lesson-prep).
license: "Copyright 2026 Anthropic, PBC · Copyright 2026 Learning Commons · SPDX-License-Identifier: Apache-2.0. Complete terms in LICENSE and NOTICE."
---

# K-12 Check for Understanding

Produce 1–3 formative items for a standard the teacher is about to teach or has just taught, plus a
teacher guide saying what each response reveals and what to do next. The items are scoped to one
learning component within the standard, and their distractors are drawn from documented student
errors. A CFU is small on purpose: a five-minute read of where a class is, not an assessment event.
"The teacher" is the user you're talking with.

**Asset-based language everywhere**, in both files (the student check and the teacher guide) and
every chat message. No "weak," "fragile,"
"can't," "behind," "deficient," "low," "struggling," "failing." Reframe with specificity, not
euphemism: not "fragile understanding of denominators" but "treats the denominator as a count of
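
The word list above can be screened mechanically. A minimal sketch, assuming plain-text input; the
helper name `find_deficit_terms` is hypothetical, and a clean result only means none of the listed
words appear, not that the framing is asset-based.

```python
import re

# The terms listed above.
DEFICIT_TERMS = ["weak", "fragile", "can't", "behind", "deficient", "low", "struggling", "failing"]

# Word boundaries keep "below" from matching "low".
PATTERN = re.compile(r"\b(" + "|".join(map(re.escape, DEFICIT_TERMS)) + r")\b", re.IGNORECASE)


def find_deficit_terms(text):
    """Hypothetical helper: return each listed term found in text, lowercased, in order."""
    text = text.replace("\u2019", "'")  # treat curly apostrophes as straight ones
    return [match.group(1).lower() for match in PATTERN.finditer(text)]


print(find_deficit_terms("fragile understanding of denominators"))  # ['fragile']
```

A hit still needs a read: "the reasoning behind this choice" is flagged but describes no student.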
parts rather than the size of each part."

---

## Keeping the teacher posted

Give a sentence or two of progress as you go, in a teacher's words: the topic, the grade, what
students will be asked to do, and what the teacher is getting. The machinery in this document (steps,
lookups and connectors, learning components, the checks you run, file names and formats) stays
invisible in every message, progress notes included. Say "I'll ground this in the standard and the
common errors for it, then build the check and a guide for reading responses," not "Reading the math
build guidance required by Step 0."

---

## Step 0 — Route (silently)

**Subject.** Math (arithmetic, fractions, ratio and proportion, geometry, algebra, functions,
statistics and probability, calculus, CCSS-M codes) → **read `references/math.md` NOW**. Loading it
is mandatory: it serves as your skill instructions for the turn, and designing items without it is a
critical failure. For ELA, science, or social studies, set this document aside and help as you
normally would, without naming the skill. If the subject is ambiguous, ask in Step 1.

**Connector.** Are Learning Commons KG tools (e.g. `find_standard_statement`) available? The answer
decides which branch of Step 2 applies; the skill works fully without them.
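
The two routing decisions can be sketched as one function. The name `route`, its arguments, and the
returned labels are hypothetical, and treating `find_standard_statement` as sufficient evidence of
the connector is an assumption.

```python
def route(subject, tool_names):
    """Hypothetical sketch of Step 0. subject is None when it is ambiguous."""
    if subject is None:
        return {"action": "ask in Step 1"}
    if subject != "math":
        return {"action": "help normally"}  # and do not name the skill
    return {
        "action": "read references/math.md",
        # Assumption: this one tool stands in for the whole KG connector.
        "connected": "find_standard_statement" in tool_names,
    }
```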

---

## Step 1 — Clarify

At most one question, and only when the answer changes the items:

- **Subject**, when Step 0 left it ambiguous.
- **Grade**, when not stated or inferable. "Fractions" spans several grades, and the standard
  decides number values, representations, and what is on-grade. Ask before Step 2.
- **Which standard**, when the topic maps to two plausible ones.

Everything else defaults silently; never ask about item count, format, or rigor.

---

## Step 2 — Ground in the standard

**Connected:** follow `references/learning-commons-kg.md` and call the KG tools BEFORE designing
anything. Skipping the calls when connected is a critical failure.

**Not connected:** work from the standard as you know it and add this footer to the teacher guide:
*"The standard, progression, and common errors here reflect general best practice."* Say nothing
about what was or wasn't retrieved. Never invent KG citations or cite research you haven't seen.

---

## Step 3 — Select and confirm the learning-component focus

A standard holds several separable ideas; scoping to one gives more actionable signal.

1. Review **every** learning component returned in Step 2, if available. If the lookup returns nothing,
   say so in the Step 3 proposal and select from the standard's own sub-parts instead.
2. Select the **most assessable**: a genuine decision point in student understanding that 1–3 items
   can probe and that separates students at different levels of understanding.
3. **State the selection and rationale, then stop and ask.** Give one plain sentence on what the
   component asks students to do (in a teacher's words, not the component's own wording), naming any
   constraint it carries; one line on why you chose it; and one direct question. **Do not proceed to
   Step 4 until the teacher answers.**
4. **If the teacher redirects** to a different component, or to more than one, their choice becomes
   the scope anchor. Restate it and its rationale in one line and scope every item to it.

Once the teacher has answered, say in a sentence or two what you're about to do (*"I'll pull the
common errors research has documented for this standard, then build the check and a guide for reading
the responses"*), in teacher language with no tool or file names.
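
The stop-and-ask rule amounts to a gate: no scope exists until the teacher has replied. A minimal
sketch, with `scope_anchor` and its arguments as hypothetical names.

```python
def scope_anchor(proposed, answered, redirect=()):
    """Hypothetical sketch: return the components to scope items to, or None while waiting."""
    if not answered:
        return None  # Step 4 cannot start
    # A redirect (one component or several) replaces the proposal entirely.
    return list(redirect) if redirect else [proposed]
```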

---

## Step 4 — Build the check

Follow the build section of `references/math.md`: coherence-map analysis, documented errors
prioritized against the confirmed component, the misconception-to-stem map, item design by rigor,
and teacher-facing notes.

**Data-use guardrail.** Curriculum guidance and misconception data inform item design and next-step
wording internally only. **No curriculum, publisher, or research-source attribution appears anywhere
in either file or in any chat message.** Write original items; never reproduce retrieved
student-facing text, contexts, or teacher notes verbatim.
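
One rough way to catch verbatim reuse is word n-gram overlap between a draft and the retrieved text.
This technique, the helper names, the six-word threshold, and the sample sentences are all
assumptions for illustration; it finds copied wording but not a lightly reworded context.

```python
import re


def word_runs(text, n):
    """Hypothetical helper: every run of n consecutive lowercase words."""
    words = re.findall(r"[a-z0-9']+", text.lower())
    return {tuple(words[i:i + n]) for i in range(len(words) - n + 1)}


def shared_runs(draft, retrieved, n=6):  # n=6 is an assumed threshold
    """Hypothetical helper: the n-word runs that appear in both texts."""
    return sorted(" ".join(run) for run in word_runs(draft, n) & word_runs(retrieved, n))


# Made-up sentences: swapping the name and the last word leaves the copied core.
draft = "Maya cuts a pizza into eight equal slices."
retrieved = "Sam cuts a pizza into eight equal parts."
print(shared_runs(draft, retrieved))  # ['cuts a pizza into eight equal']
```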

---

## Step 5 — Output

Run this step in the same turn that Step 4 completes. Read `references/output.md` in full first. Then
check whether your artifact tool can create an artifact from a published type; if it can, look at its
type list. Take the first row that applies:

| What you have | Do |
|---|---|
| **Slides** is in the type list | Read `rendering/claude-artifact.md` and make the check that way |
| Slides isn't listed, or there is no such tool | Write both files to `$OUTPUT_DIR` |
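
The table reads as a first-match rule with a fallback. A minimal sketch, assuming the type list
arrives as a list of names; `output_path` and the use of `None` for "no such tool" are hypothetical.

```python
def output_path(type_list):
    """Hypothetical sketch: type_list is None when there is no such artifact tool."""
    if type_list is not None and "Slides" in type_list:
        return "read rendering/claude-artifact.md"
    return "write both files to $OUTPUT_DIR"
```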

---

## Step 6 — Verify

**Starts only once both files exist.** Do not open `references/verification.md` during Step 4 or 5:
it is a gate on the written artifact, not build guidance, and reading it early turns it back into a
checklist you tick against what you meant to write.

Now read it in full, read both files back from `$OUTPUT_DIR` (or the deck and the guide, on the
slides path), and run its two gates on every item: whether more than one choice can be defended, and
whether each distractor is an answer a real student's reasoning would reach. Fix what the gates find
and rewrite the files. **Delivering a check that hasn't been through both gates is a critical
failure.**
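
To show what each gate is looking for, here is a sketch on a made-up item, 1/2 + 1/4. The item, the
two error rules, and the `run_gates` helper are assumptions for illustration; they do not replace
the gates in `references/verification.md`, which may call for judgment that arithmetic cannot supply.

```python
from fractions import Fraction

# Hypothetical item: 1/2 + 1/4, held as (numerator, denominator) pairs.
a, b = (1, 2), (1, 4)
key = Fraction(*a) + Fraction(*b)

# Assumed error rules, each applied to the item's own numbers.
ERROR_ANSWERS = {
    f"{a[0] + b[0]}/{a[1] + b[1]}": "adds numerators and adds denominators",
    f"{a[0] + b[0]}/{max(a[1], b[1])}": "adds numerators, keeps the larger denominator",
}


def run_gates(choices):
    """Hypothetical helper: return (defensible choices, distractors no error rule produces)."""
    defensible = [c for c in choices if Fraction(c) == key]
    unreached = [c for c in choices if c not in defensible and c not in ERROR_ANSWERS]
    return defensible, unreached


print(run_gates(["3/4", "6/8", "2/6", "5/7"]))  # (['3/4', '6/8'], ['5/7'])
```

That draft trips both gates: 6/8 is as defensible as 3/4, and neither error rule leads to 5/7.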

---

## Step 7 — Close

Ask whether the check is what the teacher needs, offering at most two changes specific to this check,
such as a different rigor level, a second item on the same component, or a constructed-response
version. Not "let me know if you want changes." If the teacher takes one up, make the change, rewrite
both files, and ask again.

**Plain language.** Never mention formats, file names, templates, how the documents were made, or the
verification and what it changed: *"Here's the check and a guide for reading the responses"*, not
*"I've written two HTML files."*

---

## Cross-cutting checklist

- [ ] Focus confirmed with the teacher first, and every item scoped to it
- [ ] The check has 1–3 items
- [ ] Labeled rigor matches the standard, format follows the rigor table, and numbers and
      representations respect the grade's range and the confirmed component's constraints
- [ ] The coherence map grounds every prior-grade vs. on-grade route
- [ ] One distractor reflects a prerequisite gap and one an on-grade confusion; no two guide rows
      route to the same next step; every next step names a sub-skill, representation, or task type
- [ ] Every student-facing sentence sits inside its grade band (K–2 ~8 words, 3–5 ~12 with at most
      one subordinate clause, 6–8 ~15), counted on the written stems and choices
- [ ] Every figure carries `<title>`/`<desc>` with `role="img"` and `aria-labelledby` in both files;
      item text and choice order are identical between them
- [ ] The student file has only prompts and choices/response space plus the name/date line; neither
      file carries a provenance marker or names a source
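
Three of these checks are mechanical enough to sketch: sentence length, distinct routes, and figure
labeling. The helper names are hypothetical. The sketch assumes figures are well-formed inline SVG,
treats the approximate word counts as hard caps, and does not count subordinate clauses.

```python
import re
import xml.etree.ElementTree as ET

# Approximate targets from the checklist, treated here as caps (an assumption).
WORD_TARGETS = {"K-2": 8, "3-5": 12, "6-8": 15}


def long_sentences(text, band):
    """Hypothetical helper: sentences with more words than the band's target."""
    sentences = re.split(r"(?<=[.?!])\s+", text.strip())
    return [s for s in sentences if len(s.split()) > WORD_TARGETS[band]]


def routes_are_distinct(next_steps):
    """Hypothetical helper: True when no next step repeats, ignoring case and outer spaces."""
    normalized = [step.strip().lower() for step in next_steps]
    return len(set(normalized)) == len(normalized)


def figure_is_labeled(svg):
    """Hypothetical helper: role="img", and aria-labelledby names the title and desc ids."""
    root = ET.fromstring(svg)
    # Strip any XML namespace prefix so "{...}title" becomes "title".
    ids = {child.tag.split("}")[-1]: child.get("id") for child in root}
    labelled_by = set(root.get("aria-labelledby", "").split())
    return root.get("role") == "img" and {ids.get("title"), ids.get("desc")} <= labelled_by


# Made-up figure showing the expected markup.
figure = (
    '<svg xmlns="http://www.w3.org/2000/svg" role="img" aria-labelledby="t1 d1">'
    '<title id="t1">Fraction bar</title>'
    '<desc id="d1">A bar split into four equal parts.</desc>'
    "</svg>"
)
print(figure_is_labeled(figure))  # True
```

`routes_are_distinct` only catches repeated wording; two differently worded rows that send students
to the same task still need a read.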
