
# Learning Commons KG — call sequences for k12-check-for-understanding

Used by Step 2 **only when the connector is available**; otherwise follow SKILL.md's not-connected
branch. Calling the KG when connected is mandatory. Every call runs **before any item
is designed**, and no raw results reach chat.

---

## Resolving the standard

Infer the code from the topic, then call
`find_standard_statement(code="<code>", academicSubject="Mathematics")`.

- **A named state framework** (TEKS, SOL, OAS, CA, MA…): pass `jurisdiction="<state>"` and use that
  framework's codes rather than a CCSS proxy.
- **Nothing returned:** retry with `keywords=[...]` set to the topic's distinctive content words.
- **`subStandards` present:** a sub-part is usually the right anchor, because a parent spanning
  several sub-parts is too broad for 1–3 items.

Store the **verbatim statement** (for the meta block, never paraphrased), the **code**, and the
**`caseIdentifierUUID`** that every call below takes. Confirm the resolved standard matches what the
teacher asked for.
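
A minimal sketch of this lookup order, where the tool returns a `standards` array and
the keyword retry drops `code`. The `resolve_standard`, `pick` and `pick_sub`
helpers and the stub data are hypothetical; `find` stands in for `find_standard_statement`.

```python
def resolve_standard(find, code, keywords, pick, pick_sub, jurisdiction=None):
    """Hypothetical helper: return the chosen standard, or None if both lookups are empty."""
    base = {"academicSubject": "Mathematics"}
    if jurisdiction:  # named state framework: `code` should be that framework's code
        base["jurisdiction"] = jurisdiction

    standards = (find(code=code, **base) or {}).get("standards")
    if not standards:  # the retry sends keywords instead of the code
        standards = (find(keywords=keywords, **base) or {}).get("standards")
    if not standards:
        return None

    result = pick(standards)  # the best-matching standard
    subs = result.get("subStandards")
    if subs:  # prefer a sub-part; keep the parent if pick_sub returns None
        result = pick_sub(subs) or result

    # Store its verbatim statement, code and caseIdentifierUUID.
    return result


def stub_find(code=None, keywords=None, **_):
    """Placeholder data only: misses on the code, hits on keywords."""
    if not keywords:
        return None
    sub = {"code": "EX.1a", "caseIdentifierUUID": "uuid-1a"}
    return {"standards": [{"code": "EX.1",
                           "caseIdentifierUUID": "uuid-1", "subStandards": [sub]}]}


print(resolve_standard(stub_find, "EX.9", ["fractions"],
                       lambda found: found[0], lambda subs: subs[0])["code"])  # EX.1a
```

`pick` and `pick_sub` are parameters because choosing the standard and the sub-part is a judgment about the teacher's request;
the stub takes the first one only to keep the example short.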

---

## Find learning components

`find_learning_components_from_standard(caseIdentifierUUID)` returns the granular learning targets
that make up the standard; these are the candidate scope anchors. Review **all** of them, since the
first one returned is not necessarily the most assessable. Any constraints a component carries
(number ranges, denominator sets, operation types, representational forms) bind item design.
**If nothing is returned**, say so in the Step 3 proposal and select from the standard's own
sub-parts instead, with the same rationale and the same pause for confirmation.
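
A rough sketch of the empty-result fallback and of how a component's constraints can bind a draft
item. It assumes the constraints have already been read into a dict; both helpers, the keys
`denominators`, `number_range`, and `numbers`, and the sample values are hypothetical.

```python
def scope_candidates(find_components, uuid, sub_parts):
    """Hypothetical helper: return (every candidate anchor, note for the Step 3 proposal)."""
    components = find_components(uuid)
    if components:
        return list(components), None  # keep all of them for review
    return list(sub_parts), "No learning components returned; selecting from sub-parts."


def broken_constraints(item, constraints):
    """Hypothetical helper: list the constraints a draft item violates (key names are assumed)."""
    broken = []
    allowed = constraints.get("denominators")
    if allowed and not set(item.get("denominators", [])) <= set(allowed):
        broken.append("denominators")
    if "number_range" in constraints:
        low, high = constraints["number_range"]  # inclusive bounds
        if any(not low <= n <= high for n in item.get("numbers", [])):
            broken.append("number_range")
    return broken


# Illustrative values only: a denominator of 5 falls outside the allowed set.
limits = {"denominators": [2, 3, 4, 6, 8], "number_range": (0, 100)}
print(broken_constraints({"denominators": [4, 5], "numbers": [12]}, limits))  # ['denominators']
```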

---

## Find progression and coherence map

Call `find_standards_progression_from_standard(caseIdentifierUUID, direction="backward")`, then make
the same call with `direction="forward"`; both are required. The results carry the
**coherence map**, and that map, not the list of codes, grounds every prior-grade vs. on-grade
route. Extract:

1. **Prerequisite understanding:** what a student must already have. Keep the specific prior
   standard **codes**; the guide routes each prerequisite-gap response to a named prior standard.
2. **The unique demand of this standard:** what a student learns *at this grade* that they didn't
   know before and won't formalize until later.
3. **The on-grade vs. off-grade error line:** which errors signal a prerequisite gap and which signal
   an on-grade confusion. Decide it here, not at write-up time.
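
The three extractions can be sketched as set operations, assuming each related standard has been
summarized as a `code` plus a set of `skills`. That summary, the helper names, and the stub data are
hypothetical; reading the actual coherence map is a judgment this only approximates.

```python
def fetch_progression(find, uuid):
    """Hypothetical helper: make both required calls, keyed by direction."""
    return {d: find(uuid, direction=d) for d in ("backward", "forward")}


def unique_demand(own_skills, progression):
    """Skills found neither in a prior standard nor in a later one."""
    elsewhere = set()
    for related in progression["backward"] + progression["forward"]:
        elsewhere |= related["skills"]  # assumption: "skills" is a set of labels
    return set(own_skills) - elsewhere


def route_error(skill, progression):
    """Return (error type, prior standard code or None) for the skill an error exposes."""
    for prior in progression["backward"]:
        if skill in prior["skills"]:
            return "prerequisite gap", prior["code"]
    return "on-grade confusion", None


def stub_find(uuid, direction):
    """Placeholder data only."""
    if direction == "backward":
        return [{"code": "EX.0", "skills": {"partition shapes"}}]
    return [{"code": "EX.2", "skills": {"add fractions"}}]


progression = fetch_progression(stub_find, "uuid-1a")
print(route_error("partition shapes", progression))  # ('prerequisite gap', 'EX.0')
```

Returning the prior code alongside the label keeps the named standard attached to the route.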

---

## Find misconceptions and guidance

`find_misconceptions_for_standard(caseIdentifierUUID, subject="Mathematics")` returns
research-grounded student errors plus instructional guidance. The **errors** drive distractor design;
the **guidance** turns "revisit prior-grade content" into a named sub-skill or task type.

Prioritize the 3–5 errors most relevant to the **confirmed learning component** rather than to the
standard as a whole. If fewer than three are relevant, fill the remaining slots from your own
knowledge, but never present one of those as a documented error. For each error, record whether it
is a **prerequisite gap** or an **on-grade confusion**.
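
A minimal sketch of that selection rule, assuming "remaining slots" means topping up to three and
that relevance to the confirmed component can be scored (0 meaning irrelevant). The helper, the
`relevance` callback, the `kind` and `documented` fields, and the sample errors are hypothetical.

```python
KINDS = {"prerequisite gap", "on-grade confusion"}


def select_errors(returned, relevance, own_knowledge, minimum=3, maximum=5):
    """Hypothetical helper: keep up to five relevant errors, topping up to three if needed."""
    relevant = [e for e in returned if relevance(e) > 0]
    relevant.sort(key=relevance, reverse=True)  # most relevant first
    chosen = [dict(e, documented=True) for e in relevant[:maximum]]

    for extra in own_knowledge:
        if len(chosen) >= minimum:  # assumption: fill only up to the minimum
            break
        chosen.append(dict(extra, documented=False))  # never marked as documented

    for e in chosen:  # every selected error needs a recorded type
        if e.get("kind") not in KINDS:
            raise ValueError(f"unclassified error: {e}")
    return chosen


# Placeholder data: two relevant results, one irrelevant, two from own knowledge.
returned = [
    {"error": "A", "score": 1, "kind": "prerequisite gap"},
    {"error": "B", "score": 0, "kind": "on-grade confusion"},
    {"error": "C", "score": 2, "kind": "on-grade confusion"},
]
own = [{"error": "D", "kind": "on-grade confusion"}, {"error": "E", "kind": "prerequisite gap"}]
picked = select_errors(returned, lambda e: e["score"], own)
print([e["error"] for e in picked])  # ['C', 'A', 'D']
```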

**Attribution:** never name any of these sources (publishers, curricula, and research datasets
alike) in either file or in any chat message (SKILL.md's data-use guardrail).
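
One possible last check on outgoing text, assuming the source names seen in the KG results were
collected into a list. The `leaked_sources` helper and the names used here are hypothetical, and a
literal match will miss abbreviations or paraphrased titles.

```python
import re


def leaked_sources(text, source_names):
    """Hypothetical helper: return each source name that appears in text as a whole phrase."""
    return [
        name for name in source_names
        # Lookarounds stop a name from matching inside a longer word.
        if re.search(rf"(?<!\w){re.escape(name)}(?!\w)", text, re.IGNORECASE)
    ]


names = ["Example Press", "Sample Dataset"]  # placeholder names
print(leaked_sources("Distractor adapted from example press.", names))  # ['Example Press']
```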

---

**KG phase complete. Proceed to Step 3's focus proposal (or Step 4 if it is confirmed).**

---

Copyright 2026 Anthropic, PBC · Copyright 2026 Learning Commons · SPDX-License-Identifier: Apache-2.0
