# Math — k12-check-for-understanding

Your full instruction set for the build (SKILL.md Step 4).

---

## 1. Aspect of rigor

The standard's own wording settles it: *understand*, *explain*, *represent* → **conceptual**;
*fluently*, *compute*, a bare *solve* → **procedural**; *use … to solve real-world problems* →
**application**; spanning two → **Mixed**, saying which item covers which. Label it in the meta
block; it drives item format, representation, and what a good distractor looks like.
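A minimal sketch of that rule, to show the one place the cues overlap: *solve* inside the real-world
phrase counts toward application, not procedure. The function `rigor`, the exact-word matching, and
the `Unclear` fallback are assumptions for illustration; reading the standard still decides.

```python
import re

# Cue words taken from the rule above.
CONCEPTUAL = {"understand", "explain", "represent"}
PROCEDURAL = {"fluently", "compute", "solve"}
REAL_WORLD = "to solve real-world problems"


def rigor(statement: str) -> str:
    """Hypothetical helper: first-pass rigor label for a standard's statement."""
    text = statement.lower()
    found = set()
    if re.search(r"\buse\b.*" + re.escape(REAL_WORLD), text):
        found.add("Application")
        # Drop the phrase so its "solve" is not counted again as procedural.
        text = text.replace(REAL_WORLD, " ")
    words = set(re.findall(r"[a-z]+", text))
    if words & CONCEPTUAL:
        found.add("Conceptual")
    if words & PROCEDURAL:
        found.add("Procedural")
    if len(found) > 1:
        return "Mixed"
    # Assumption: "Unclear" marks a statement with no cue word, to be read by hand.
    return found.pop() if found else "Unclear"


# Invented statement, not a real standard.
print(rigor("Use ratios to solve real-world problems."))  # Application
```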

---

## 2. Map documented errors to stem features

Build this map from the errors prioritized in `references/learning-commons-kg.md` before writing any
item. For each: *what would a student reasoning this way do here, and what must the stem contain to
give them the chance?*

| Error pattern | Prerequisite gap or on-grade? | Stem feature needed |
|---|---|---|
| [pattern] | [which] | [what must appear in the stem] |

The map is internal working; it appears in neither output file. **A distractor invented after the
stem was written comes out merely wrong rather than plausible**, and discriminates nothing.
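A worked sketch of why the stem feature comes first. The error (add the numerators, keep the larger
denominator) and both stems are illustrative assumptions, not entries from the retrieved errors.

$$
\begin{aligned}
\text{Like denominators:}\quad & \tfrac{1}{4}+\tfrac{2}{4}
  && \text{error gives } \tfrac{1+2}{4}=\tfrac{3}{4}
  && \text{correct: } \tfrac{3}{4} \\
\text{Unlike denominators:}\quad & \tfrac{1}{2}+\tfrac{1}{4}
  && \text{error gives } \tfrac{1+1}{4}=\tfrac{2}{4}
  && \text{correct: } \tfrac{2}{4}+\tfrac{1}{4}=\tfrac{3}{4}
\end{aligned}
$$

The first stem hides the error because it lands on the key. The second exposes it, so this row's stem
feature would read "unlike denominators" and 2/4 would be its distractor.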

---

## 3. Item design

Write 1–3 items; one that discriminates beats three that don't.

| Rigor | Format |
|---|---|
| **Conceptual** | Multiple choice (MC), multiple select, or constructed response (CR), whichever reveals the understanding rather than the computation |
| **Procedural** | CR is primary; at most one multiple-choice item |
| **Application** | CR, with the student's approach and reasoning visible |

- **Representation.** Conceptual K–8: at least one item includes or describes a diagram, number line,
  area model, or tape diagram — an all-symbolic conceptual item measures procedure instead.
  Procedural: at least one item shows work as a student would — a partially worked problem, a worked
  example with an error to find, or a show-your-work prompt. Any representational form the confirmed
  component names is the one to use.
- **Number values** stay in the range the standard and grade expect: above it, a conceptual check
  becomes an arithmetic obstacle course; below it, a student can just count.
- **Discrimination.** At least one item lets a student reach the correct answer by a faulty method,
  or exposes partial understanding in a "correct" response.
- **Every item reveals thinking, not just correctness.** MC: every distractor maps to a named error
  from the map. CR: the prompt explicitly asks for the explanation, justification, or work — *"How do
  you know?"* at grade 3, *"Explain how you decided"* at grade 6.
- **Figures state in words what they show** — "4 groups of 3 dots each", not "dice"
  (`references/output.md` has the markup). **And what a picture cannot say, the stem says:** *"Which
  expression shows the number of groups times the size of each group?"* is settled by figure plus
  stem; *"Which expression matches the picture?"* is not, because factor order is a convention the
  picture cannot carry.
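A worked sketch of the **Discrimination** rule. The faulty method (the larger numerator means the
larger fraction) and both fraction pairs are illustrative assumptions.

$$
\begin{aligned}
\tfrac{3}{4} \text{ vs } \tfrac{2}{5}:\quad & \tfrac{15}{20} > \tfrac{8}{20}
  && \text{faulty method picks } \tfrac{3}{4} \text{ (correct answer)} \\
\tfrac{2}{3} \text{ vs } \tfrac{3}{8}:\quad & \tfrac{16}{24} > \tfrac{9}{24}
  && \text{faulty method picks } \tfrac{3}{8} \text{ (wrong answer)}
\end{aligned}
$$

On the first pair the answer alone looks secure, and only *"How do you know?"* separates "3 is more
than 2" from a comparison of sizes.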

### Multiple-choice items

- Each distractor corresponds to one specific error from the map; prefer documented ones.
- At least one reflects a **prerequisite gap** and at least one an **on-grade confusion**, so
  responses route to different next steps.
- The key is not distinguishable by format, length, or specificity.
- **A distractor is a place a real student's reasoning lands**: applied to this stem's numbers, the
  error produces exactly that choice. `references/verification.md` checks this on the written files.
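These rules can be sketched for a fraction-addition stem by running each mapped error on the stem's
numbers and comparing the results with the choices. The three errors, their gap/on-grade tags, and
`check_item` are hypothetical, and this is not the procedure in `references/verification.md`.

```python
from collections import defaultdict
from fractions import Fraction

# Hypothetical error map for a/b + c/d: name -> (kind, what the student writes).
# Results are (numerator, denominator) pairs, so 2/6 is not reduced to 1/3.
ERRORS = {
    "adds the denominators too": ("prerequisite", lambda a, b, c, d: (a + c, b + d)),
    "keeps the larger denominator": ("on-grade", lambda a, b, c, d: (a + c, max(b, d))),
    "rescales denominators only": ("on-grade", lambda a, b, c, d: (a + c, b * d)),
}


def check_item(stem, key, distractors):
    """Hypothetical helper: return a list of problems, empty if the item passes."""
    a, b, c, d = stem
    problems = []
    if Fraction(*key) != Fraction(a, b) + Fraction(c, d):
        problems.append("key is wrong")

    # Where each error lands on this stem's numbers.
    landing = defaultdict(list)
    for kind, rule in ERRORS.values():
        landing[rule(*stem)].append(kind)

    kinds = set()
    for n, m in distractors:
        hits = landing.get((n, m), [])
        if len(hits) != 1:
            problems.append(f"{n}/{m} maps to {len(hits)} errors, expected 1")
        if Fraction(n, m) == Fraction(*key):
            problems.append(f"{n}/{m} equals the key")
        kinds.update(hits)
    if kinds != {"prerequisite", "on-grade"}:
        problems.append("needs both a prerequisite and an on-grade distractor")
    return problems


# 1/2 + 1/3, key 5/6: each distractor is where exactly one error lands.
print(check_item((1, 2, 1, 3), (5, 6), [(2, 5), (2, 3), (2, 6)]))  # []
```

Swapping 2/6 for 3/5 would be flagged: it is wrong, but none of the mapped errors produces it.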

### Student-facing language sits at the grade's reading level

Above-grade wording puts a reading question inside the math question, and the student lands on a
distractor that reports a misconception they don't have. This applies to every string a student
reads: stems, choices, directions, figure `<title>`/`<desc>`.

- **Vocabulary.** Terms this grade's instruction teaches stay — *numerator*, *denominator*, *equal
  parts* belong in a grade 3 item. Every other word is the one the grade already has: *split into 4
  equal parts*, not *partitioned into fourths*; *find*, not *determine*. Standard wording is written
  for adults, so the meta block quotes it verbatim for the teacher and the item says the same idea in
  the students' words.
- **Sentences.** One idea each, actor first, present tense, no idioms. **K–2** about 8 words; **3–5**
  about 12 and at most one subordinate clause; **6–8** about 15; **9–12** length comes from the
  mathematics. A sentence past its band carries something the mathematics didn't ask for: split it.
  Prefer a familiar context: it costs no extra reading, while an unfamiliar one must be understood first.
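A minimal sketch of the sentence-length bands. Coding kindergarten as grade 0, splitting on end
punctuation, and the helper names are assumptions. The bands are approximate, so treat a flagged
sentence as one to reread rather than an automatic failure.

```python
import re
from typing import List, Optional


def band_limit(grade: int) -> Optional[int]:
    """Approximate words per sentence. Assumption: kindergarten is grade 0."""
    if grade <= 2:
        return 8
    if grade <= 5:
        return 12
    if grade <= 8:
        return 15
    return None  # 9-12: length comes from the mathematics


def long_sentences(text: str, grade: int) -> List[str]:
    """Hypothetical helper: sentences with more words than the grade's band."""
    limit = band_limit(grade)
    if limit is None:
        return []
    # Assumption: a sentence ends at ., ? or ! followed by whitespace.
    sentences = re.split(r"(?<=[.?!])\s+", text.strip())
    return [s for s in sentences if len(s.split()) > limit]


# Invented grade 3 stem, before and after splitting into one idea per sentence.
before = "Ana splits a sandwich into 4 equal parts and then eats 1 part, so what fraction is left?"
after = "Ana splits a sandwich into 4 equal parts. She eats 1 part. What fraction is left?"
print(len(long_sentences(before, 3)), len(long_sentences(after, 3)))  # 1 0
```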

**Stems and choices are student-facing**: no annotation, symbol, label, bolding, or formatting that
identifies the key, references an error pattern, or names a next step. Drafting them clean from the
start makes the handout safe to hand over unedited.

---

## 4. Teacher-facing notes

For each item:

1. **What each response reveals** — one row per choice for MC, the expected response types for CR,
   describing the **observable behavior**: what the student writes, draws, or circles, not an
   inferential label. "Adds the denominators as well as the numerators" is usable; "doesn't
   understand fraction addition" is not.
2. **The next step.** Name which kind it is from the coherence map — **prerequisite gap** (prior-grade
   content not yet secure) or **on-grade confusion** (this standard's own demand) — then make it
   concrete from the retrieved guidance: the specific sub-skill, representation, or task type. A
   prerequisite-gap row routes to a **named prior standard code**, never "review earlier work."
3. **What to look for across responses** — two or three sentences on whether a shared pattern points
   to one prior-grade gap that routes several students together, or to scattered on-grade confusions
   that each need different handling. **If two rows route to the same next step, the data isn't
   separating them.**
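The two routing rules (a prerequisite-gap row names a prior standard code, and no two rows route
alike) can be sketched as a check over one item's rows. The row layout, `routing_problems`, the sample
next steps, and the code `PRIOR.1` are hypothetical placeholders.

```python
from collections import Counter


def routing_problems(rows):
    """Hypothetical helper. Each row is (choice, kind, prior_code, next_step)."""
    problems = []
    for choice, kind, prior_code, _ in rows:
        if kind == "prerequisite gap" and not prior_code:
            problems.append(f"{choice}: no prior standard code")
    # Assumption: "route alike" means the same code and the same next-step text.
    routes = Counter((code, step) for _, _, code, step in rows)
    for (_, step), count in routes.items():
        if count > 1:
            problems.append(f"{count} rows share the route: {step}")
    return problems


# Invented rows for the distractors of one item; PRIOR.1 is a placeholder code.
rows = [
    ("A", "prerequisite gap", "PRIOR.1", "add unit fractions on a number line"),
    ("B", "on-grade confusion", None, "rename both addends with an area model"),
    ("C", "on-grade confusion", None, "find the error in a worked example"),
]
print(routing_problems(rows))  # []
```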

---

## Meta-block content (templates: `references/output.md`)

Six rows, in this order (the closing **Copyright** bullet is a rule, not a seventh row):

- **`Standard`** — the verbatim statement retrieved in Step 2, never paraphrased, with its code.
- **`Grade`** — the grade the items are written for.
- **`Rigor`** — Conceptual / Procedural / Application / Mixed.
- **`Learning goal`** — two sentences: what a student who has this can do, scoped to the confirmed
  focus, and how that shows up in these items.
- **`Prerequisite standards`** — the 1–3 most relevant backward-progression standards, code plus a
  short gist; use the same codes the guide routes prerequisite-gap responses to.
- **`Leads to`** — the 1–2 most relevant forward-progression standards, by code.
- **Copyright:** never reproduce retrieved problem text, contexts, or teacher notes verbatim, and
  never name the curriculum, publisher, or research source.
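A minimal sketch of the countable meta-block constraints: row order, rigor label, list sizes, and
agreement with the guide's codes. Holding the block as a dict, `meta_problems`, and the codes `PRIOR.1`
and `NEXT.1` are assumptions; the actual markup lives in `references/output.md`.

```python
ROWS = ["Standard", "Grade", "Rigor", "Learning goal", "Prerequisite standards", "Leads to"]
RIGOR = {"Conceptual", "Procedural", "Application", "Mixed"}


def meta_problems(meta, guide_codes):
    """Hypothetical helper. guide_codes: codes the guide routes prerequisite gaps to."""
    if list(meta) != ROWS:  # dicts keep insertion order
        return ["rows missing or out of order"]
    problems = []
    if meta["Rigor"] not in RIGOR:
        problems.append("unknown rigor label")
    prerequisites = meta["Prerequisite standards"]  # assumption: code -> short gist
    if not 1 <= len(prerequisites) <= 3:
        problems.append("list 1-3 prerequisite standards")
    if set(prerequisites) != set(guide_codes):
        problems.append("prerequisite codes differ from the guide's")
    if not 1 <= len(meta["Leads to"]) <= 2:
        problems.append("list 1-2 forward standards")
    return problems


# Placeholder values only; PRIOR.1 and NEXT.1 are not real standard codes.
meta = {
    "Standard": "[code and verbatim statement]",
    "Grade": "3",
    "Rigor": "Conceptual",
    "Learning goal": "[two sentences]",
    "Prerequisite standards": {"PRIOR.1": "[short gist]"},
    "Leads to": ["NEXT.1"],
}
print(meta_problems(meta, ["PRIOR.1"]))  # []
```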

---

Copyright 2026 Anthropic, PBC · Copyright 2026 Learning Commons · SPDX-License-Identifier: Apache-2.0
