# Output — k12-check-for-understanding

Read in full before writing (SKILL.md, Step 5).

---

## The two documents

Every check produces **two separate self-contained `.html` files** — never one combined file, never
markdown.

- **`cfu_[topic-slug]_student.html`**: printable and distributable as-is. It holds the item prompts,
  the answer choices (or response space for a constructed-response item), and a name/date line,
  nothing else. No meta block, no correct-answer marker, no source label, no next-step language.
- **`cfu_[topic-slug]_teacher.html`**: the meta block, the focus and progression callouts, each item
  repeated in full with its correct answer and interpretation guide, and the what-to-look-for
  summary.
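
One way to confirm the student file stays clean is to scan it for teacher-only material. This is a
minimal sketch: the class names come from the teacher template, while `student_leaks` and the phrase
list are hypothetical and not exhaustive.

```python
import re

# Class names used only by the teacher template.
TEACHER_ONLY_CLASSES = {
    "meta", "meta-label", "meta-value", "correct-answer", "correct-row",
    "lc-focus", "progression-ctx", "look-for",
}
# Assumption: a short, incomplete list of teacher-only wording (lowercase).
TEACHER_ONLY_PHRASES = ("correct answer:", "suggested next step", "what it suggests")


def student_leaks(student_html: str) -> list[str]:
    """Hypothetical helper: list teacher-only classes and phrases found in the student file."""
    leaks = []
    # Assumes double-quoted class attributes, as in the templates.
    for attr in re.findall(r'class="([^"]*)"', student_html):
        leaks += [name for name in attr.split() if name in TEACHER_ONLY_CLASSES]
    lowered = student_html.lower()
    leaks += [phrase for phrase in TEACHER_ONLY_PHRASES if phrase in lowered]
    return leaks
```

An empty list means only that none of these markers appear; the file still needs a read-through.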

`[topic-slug]` is a few lowercase hyphenated words, such as `equivalent-fractions`. **Item text is
identical across the two files**: same prompts, choices, order, and figures. Write each item once
and reuse it in both, so the handout is safe to hand over without redacting anything.
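
The slug rule and the write-once rule can be sketched together. The helper names (`topic_slug`,
`item_core`) and the sample item are hypothetical; the class names match the templates.

```python
import re
from html import escape


def topic_slug(topic: str) -> str:
    """Hypothetical helper: lowercase the topic and join its words with hyphens."""
    return re.sub(r"[^a-z0-9]+", "-", topic.lower()).strip("-")


def item_core(number: int, prompt: str, choices: list[str], figure: str = "") -> str:
    """Hypothetical helper: the item markup both files share (up to four choices, A to D)."""
    rows = "\n".join(
        f"<li><strong>{letter}.</strong> {escape(text)}</li>"
        for letter, text in zip("ABCD", choices)
    )
    return (
        f'<div class="item-number">Item {number}</div>\n'
        f'<div class="item-prompt">{escape(prompt)}</div>\n'
        f'{figure}\n<ul class="choices">\n{rows}\n</ul>'
    )


slug = topic_slug("Equivalent Fractions")
student_name = f"cfu_{slug}_student.html"
teacher_name = f"cfu_{slug}_teacher.html"

# Build the item once (sample content, for illustration only) ...
core = item_core(1, "Which fraction is equal to 1/2?", ["1/4", "2/4", "2/3", "4/2"])
# ... then wrap the same string for each file. Only the teacher copy gains the answer.
student_item = f'<div class="item">\n{core}\n</div>'
teacher_item = (
    f'<div class="item">\n{core}\n'
    '<div class="correct-answer">✓ Correct answer: B. 2/4</div>\n</div>'
)
```

Because both wrappers interpolate the same `core` string, the item text cannot drift between files.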

---

## Writing the files

Write both files **into `$OUTPUT_DIR`**: run `mkdir -p "$OUTPUT_DIR"`, then write
`"$OUTPUT_DIR"/cfu_equivalent-fractions_student.html` and the matching `_teacher.html`. That is where
this runtime delivers from; a file written only to `/tmp` never reaches the teacher. Then list the
directory and confirm both files are present and non-trivial in size. If `$OUTPUT_DIR` is not set,
present both documents inline in your reply, clearly separated. Both render standalone: styles inline
in a `<style>` block, no external CSS, fonts, or scripts.
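
A minimal sketch of that sequence, assuming a hypothetical `deliver` helper. The 500-byte threshold
for "non-trivial" and the pattern for external resources are assumptions, not values set by this
skill.

```python
import os
import re
from pathlib import Path

MIN_BYTES = 500  # Assumption: anything smaller is treated as an empty or truncated file.
# Assumption: these patterns cover the usual ways a page loads outside CSS, fonts, or scripts.
EXTERNAL = re.compile(
    r"""<link\b|<script\b[^>]*\bsrc=|@import|url\(\s*["']?(?:https?:)?//""", re.IGNORECASE
)


def deliver(files: dict[str, str]) -> bool:
    """Hypothetical helper: write name -> HTML into $OUTPUT_DIR. False means reply inline."""
    for name, text in files.items():
        if EXTERNAL.search(text):
            raise ValueError(f"{name} loads an external resource")

    out = os.environ.get("OUTPUT_DIR")
    if not out:
        return False

    out_dir = Path(out)
    out_dir.mkdir(parents=True, exist_ok=True)  # same effect as mkdir -p
    for name, text in files.items():
        (out_dir / name).write_text(text, encoding="utf-8")

    # Check the files on disk; stat() raises if one is missing.
    for name in files:
        if (out_dir / name).stat().st_size < MIN_BYTES:
            raise RuntimeError(f"{name} is suspiciously small")
    return True
```

The SVG `xmlns` value is a namespace name rather than a fetched resource, so the pattern leaves it
alone.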

---

## Figures

Read back as text, an inline `<svg>` says nothing about what it shows, so every figure also carries
its content in words: `<title>4 groups of 3 dots each</title>` and `<desc>Four squares in a row. Each
square contains 3 dots, for 12 dots in total.</desc>`, wired up as below.

- **`<title>`** names the structure in the terms the item is read in — "4 groups of 3 dots each", not
  "dice"; **`<desc>`** adds what a student needs to work the item from that text alone. Both are
  student-facing, so both read at the grade's level.
- **The description leaves the item's work undone.** Before writing it, name the one thing the item
  asks the student to do (count the parts, identify the coin, compare the two amounts), then write
  the text so a student working from it alone still has to do that thing. Where an item shows a line
  split into fourths and asks which point is at 3/4, *"points A, B, C and D, one on each mark after
  0"* leaves the counting to the student; *"Point C is 3 jumps from 0"* does it for them. Where the
  question is what a coin is worth, *"a small silver coin with a ridged edge"* leaves the
  recognition to the student; *"a dime"* does not. An item is given away when the text names the
  property the question asks for (the count, the position, the identity, the comparison), whether or
  not the answer itself appears.
- **It states only what the picture carries.** A comparison needs both things drawn: with a single
  coin on the page, *"one of the smaller coins in the jar"* reports something no reader can see.
- Put `role="img"` on the `<svg>` and point `aria-labelledby` at the ids of both the `<title>` and
  the `<desc>`, so a screen reader announces them. Identical markup goes in **both** files. Where the
  answer depends on a property only the figure carries, the stem names that property too.
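
The fourths example could be built as follows. This is a sketch: `accessible_svg`, `number_line`,
and the coordinates are hypothetical, while the `viewBox` and the `i1-t` / `i1-d` id pattern follow
the student template.

```python
from html import escape


def accessible_svg(item: int, title: str, desc: str, shapes: str) -> str:
    """Hypothetical helper: wrap shapes in an SVG labelled by its title and desc."""
    t_id, d_id = f"i{item}-t", f"i{item}-d"  # the item number keeps ids unique on the page
    return (
        f'<svg viewBox="0 0 420 110" role="img" aria-labelledby="{t_id} {d_id}" '
        'xmlns="http://www.w3.org/2000/svg">'
        f'<title id="{t_id}">{escape(title)}</title>'
        f'<desc id="{d_id}">{escape(desc)}</desc>{shapes}</svg>'
    )


def number_line(labels: str) -> str:
    """Hypothetical helper: a 0-to-1 line with one labelled point on each mark after 0."""
    left, right, y = 30, 390, 60  # assumed layout inside the 420 x 110 viewBox
    step = (right - left) / len(labels)
    parts = [f'<line x1="{left}" y1="{y}" x2="{right}" y2="{y}" stroke="#1a1a1a"/>']
    for k in range(len(labels) + 1):
        x = left + k * step
        parts.append(f'<line x1="{x:g}" y1="{y - 8}" x2="{x:g}" y2="{y + 8}" stroke="#1a1a1a"/>')
        if k > 0:  # no point on the 0 mark
            parts.append(f'<circle cx="{x:g}" cy="{y}" r="5" fill="#1a1a1a"/>')
            parts.append(f'<text x="{x:g}" y="{y - 18}" text-anchor="middle">{labels[k - 1]}</text>')
    for x, name in ((left, "0"), (right, "1")):
        parts.append(f'<text x="{x}" y="{y + 30}" text-anchor="middle">{name}</text>')
    return "".join(parts)


figure = accessible_svg(
    1,
    "A number line from 0 to 1",
    # Says where the points sit, but not how many parts there are or how far C is from 0.
    "The marks are evenly spaced. There are points A, B, C and D, one on each mark after 0. "
    "The last mark is 1.",
    number_line("ABCD"),
)
```

Neither string says "fourths" or gives a jump count, so a student working from the text alone still
has to count the parts.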

---

## No provenance or process talk

Neither file says where anything came from: no `KG` or `Training` badge on a distractor row, no
Source column, no badge in the meta block or on a callout, and no note that a lookup returned
nothing. An empty progression result is a fact about the retrieval, not about the mathematics, so the
guide states the prerequisite and next-step routing it does have and says nothing about the rest.
Retrieved data still shapes every row; the file stops narrating it. (Third-party names stay out under
SKILL.md's data-use guardrail.)

Both files also read as though the check simply exists. `Confirmed with teacher`,
`by teacher request`, `as you asked`, any badge holding them, and any trace of the checks you ran
before delivering are all the conversation showing through the artifact; leave them out. Write the
focus as a fact about the mathematics: *"Two components: identifying coin values, and adding a mixed
set of coins"*.
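
The literal markers named in this section are easy to scan for. A minimal sketch, assuming a
hypothetical `provenance_hits` helper; the last pattern is a guess at how an empty lookup might be
worded, and paraphrased process talk will slip past all of them.

```python
import re

PATTERNS = [
    r"\bKG\b",  # case-sensitive, so the unit "kg" is not flagged
    r"\bTraining\b",
    r"<th\b[^>]*>\s*Source\s*</th>",
    r"(?i)confirmed with teacher",
    r"(?i)by teacher\s+request",
    r"(?i)as you asked",
    r"(?i)\bno results? (?:found|returned)\b",  # assumption: typical empty-lookup wording
]


def provenance_hits(document: str) -> list[str]:
    """Hypothetical helper: every provenance or process marker found, HTML comments included."""
    return [m.group(0) for pattern in PATTERNS for m in re.finditer(pattern, document)]
```

Run it on both files, and treat a hit as something to read rather than delete blindly: a word
problem can legitimately start a sentence with "Training".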

---

## Styles

Base block, in both files. It goes first in the `<style>` block so the per-file rules can override it:

```css
body{font-family:Georgia,serif;margin:40px auto;padding:0 24px;color:#1a1a1a}
h1{font-size:1.35em;color:#2c2c2c;border-bottom:2px solid #444;padding-bottom:8px}
.item-number{font-size:.85em;font-weight:bold;text-transform:uppercase;color:#555;margin-bottom:8px}
.item-prompt{font-size:1.05em;line-height:1.7;margin-bottom:14px}
.choices{list-style:none;padding:0;margin:0 0 16px}
.choices li{padding:9px 13px;margin:7px 0;border:1px solid #767676;border-radius:4px}
```

Student file adds:

```css
body{max-width:700px}
.name-line{margin:20px 0 32px}
.name-line span{display:inline-block;border-bottom:1px solid #767676;min-width:220px;margin-left:6px}
.item{margin:32px 0;page-break-inside:avoid}
.response-line{border-bottom:1px solid #767676;height:32px;margin:8px 0}
@media print{body{margin:0;padding:0 12px}}
```

Teacher file adds:

```css
body{max-width:800px;background:#fafaf8}
h1{border-bottom-color:#d4a843}
h2{font-size:.95em;text-transform:uppercase;color:#666;margin:20px 0 8px}
.meta{background:#fff;border:1px solid #e0ddd5;border-radius:6px;padding:16px 20px;margin:20px 0;display:grid;grid-template-columns:200px 1fr;gap:0 12px}
.meta-label,.meta-value{padding:8px 0;border-bottom:1px solid #f0ede5}
.meta-label{font-weight:bold;color:#555}
.meta-label:last-of-type,.meta-value:last-of-type{border-bottom:none}
.item{background:#fff;border:1px solid #e0ddd5;border-radius:6px;padding:20px 24px;margin:24px 0}
.correct-answer{color:#2d6a2d;font-weight:bold;margin-bottom:16px}
table{width:100%;border-collapse:collapse;font-size:.92em}
th{background:#f0ede6;text-align:left;padding:10px 12px;border-bottom:2px solid #ddd}
td{padding:10px 12px;border-bottom:1px solid #eee;vertical-align:top;line-height:1.5}
tr.correct-row td{background:#f0f7f0}
.look-for,.lc-focus,.progression-ctx{padding:14px 18px;margin:20px 0;border-radius:6px;line-height:1.6}
.look-for{background:#fef9ec;border-left:4px solid #d4a843}
.lc-focus{background:#f1f8e9;border:1px solid #c5e1a5}
.progression-ctx{background:#f0f4ff;border:1px solid #b8c8f0}
.look-for strong,.lc-focus strong,.progression-ctx strong{display:block;margin-bottom:6px;font-size:.85em;text-transform:uppercase}
.look-for strong{color:#7a5c00} .lc-focus strong{color:#2e7d32} .progression-ctx strong{color:#1a56c4}
```

---

## Student-facing template

Open with `<!DOCTYPE html>`, `<html lang="en">`, and a `<head>` carrying `<meta charset="UTF-8">`, the
viewport meta, `<title>CFU: [Topic]</title>`, and `<style>` with the base + student rules. Then:

```html
<body>
<main>

<h1>[Topic/Concept]</h1>
<div class="name-line">Name: <span>&nbsp;</span> &nbsp;&nbsp; Date: <span>&nbsp;</span></div>

<!-- Repeat per item. Prompt, figure (if any), and choices only; nothing else. -->
<div class="item">
  <div class="item-number">Item 1</div>
  <div class="item-prompt">
    [Prompt text — identical to the teacher file. Where the answer turns on a property only the
    figure shows, this names that property.]
  </div>
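  <!-- Omit when the item has no figure. Ids must be unique: i2-t / i2-d for item 2, and so on. -->
  <svg viewBox="0 0 420 110" role="img" aria-labelledby="i1-t i1-d"
       xmlns="http://www.w3.org/2000/svg">
    <title id="i1-t">[what the figure shows, in the terms the item is read in]</title>
    <desc id="i1-d">[enough detail to work the item from this text alone, leaving its work undone]</desc>
    <!-- The figure's shapes go here -->
  </svg>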
  <ul class="choices">
    <li><strong>A.</strong> [Choice A]</li>
    <li><strong>B.</strong> [Choice B]</li>
    <!-- C, D likewise -->
  </ul>
  <!-- Constructed response instead: a few <div class="response-line"></div> in place of the <ul> -->
</div>

</main>
</body>
</html>
```
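
The template starts at `<body>`, so here is a sketch of the full shell around it. The `page` helper
is hypothetical, and the viewport value is the common default, assumed here because the section does
not spell one out.

```python
from html import escape


def page(title: str, base_css: str, file_css: str, main_html: str) -> str:
    """Hypothetical helper: one standalone HTML document with its styles inline."""
    # The viewport content value is an assumption; file_css follows base_css so it wins ties.
    return f"""<!DOCTYPE html>
<html lang="en">
<head>
<meta charset="UTF-8">
<meta name="viewport" content="width=device-width, initial-scale=1">
<title>{escape(title)}</title>
<style>
{base_css}
{file_css}
</style>
</head>
<body>
<main>
{main_html}
</main>
</body>
</html>
"""


# Shortened CSS and body, for illustration only.
student_page = page(
    "CFU: Equivalent fractions",
    "body{font-family:Georgia,serif}",
    "body{max-width:700px}",
    "<h1>Equivalent fractions</h1>",
)
```

The teacher file can call the same function with its own title and rules.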

---

## Teacher-facing template

**The prose fields are teacher notes, not assessment specs.** One thought per sentence, under about
35 words; the plain phrase leads and the technical term follows in parentheses; the student is the
subject. *"Students can locate a non-unit fraction on a number line by counting the total number of
equal parts (denominator)…"* is a teacher's note; *"Reveal whether a student can coordinate both
parts of locating…"* describes the design of the check.
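
The length limit and the spec voice can be checked roughly. In this sketch `note_flags` is
hypothetical, the sentence split is a simple heuristic, and every opener except "Reveal whether" is
an assumption.

```python
import re

WORD_LIMIT = 35
# "Reveal whether" is from the example; the other openers are assumed.
SPEC_OPENERS = ("Reveal whether", "Assess whether", "This item", "This check")


def note_flags(field: str) -> list[tuple[str, str]]:
    """Hypothetical helper: (reason, sentence) pairs for sentences worth rewriting."""
    # Split only where whitespace and a capital follow, so codes like 3.NF.A.2 stay whole.
    sentences = re.split(r"(?<=[.?!])\s+(?=[A-Z])", field.strip())
    flags = []
    for sentence in sentences:
        if len(sentence.split()) >= WORD_LIMIT:
            flags.append(("too long", sentence))
        if sentence.startswith(SPEC_OPENERS):
            flags.append(("spec voice", sentence))
    return flags
```

It cannot tell whether a sentence holds one thought or two; that remains a judgment call.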

Same shell, with `<title>CFU: [Topic] — Teacher Guide</title>` and the base + teacher rules.

```html
<body>
<main>

<h1>CFU: [Topic/Concept] — Teacher Guide</h1>

<div class="meta">
  <!-- One label/value span pair per row, these six in this order. Contents per references/math.md. -->
  <span class="meta-label">Standard</span>
  <span class="meta-value">[CCSS code] — [verbatim standard language from the retrieval]</span>
  <span class="meta-label">Grade</span>
  <span class="meta-value">[Grade]</span>
  <span class="meta-label">Rigor</span>
  <span class="meta-value">[Conceptual / Procedural / Application / Mixed]</span>
  <span class="meta-label">Learning goal</span>
  <span class="meta-value">[Two sentences, one thought each, under about 30 words. First: what a student who has this can do — "Students can …", scoped to the confirmed focus. Second: how that shows up in these items. Not "students understand [standard]".]</span>
  <span class="meta-label">Prerequisite standards</span>
  <span class="meta-value">[1–3 codes, each with a short gist]</span>
  <span class="meta-label">Leads to</span>
  <span class="meta-value">[1–2 codes]</span>
</div>

<div class="lc-focus">
  <strong>Focus</strong>
  [Three or four short sentences, students as the subject, one thought each: what students do in a teacher's words; the constraints the confirmed focus carries (number range, denominator set, operation, representational form) in a sentence of their own; why this focus now. A fact about the mathematics, not how it was settled.]
</div>

<div class="progression-ctx">
  <strong>Progression &amp; coherence context</strong>
  [2–3 sentences: what prerequisite understanding this assumes, what makes this standard's demand distinctive at this grade, and how that decides whether a response routes prior-grade or on-grade.]
</div>

<!-- Repeat per item -->
<div class="item">
  <!-- the same item-number / item-prompt / figure / choices markup as the student file, verbatim -->
  <h2>Correct answer &amp; interpretation guide</h2>
  <div class="correct-answer">✓ Correct answer: [Answer]</div>

  <table>
    <thead>
      <tr><th scope="col" style="width:22%">Response</th><th scope="col" style="width:40%">What it suggests</th><th scope="col">Suggested next step</th></tr>
    </thead>
    <tbody>
      <tr class="correct-row">
        <td>[Correct answer]</td>
        <td>Student [what they can now do, per the confirmed focus]</td>
        <td>[What extends or advances this]</td>
      </tr>
      <tr>
        <td>A. [Distractor]</td>
        <td>[What the student did, observably] — prerequisite gap: [prior-grade content not yet secure]</td>
        <td>[The specific prior standard code and the sub-skill to revisit]</td>
      </tr>
      <tr>
        <td>B. [Distractor]</td>
        <td>[What the student did, observably] — on-grade confusion: [which part of this demand]</td>
        <td>[Sub-skill or representation — distinct from every other row]</td>
      </tr>
      <!-- One row per remaining choice, same shape -->
    </tbody>
  </table>
</div>

<div class="look-for">
  <strong>What to look for across responses</strong>
  [2–3 sentences, grounded in the coherence map: whether a shared pattern points to one prior-grade gap those students can all be routed to, versus scattered on-grade confusions each needing different handling. Asset-based.]
</div>

</main>
</body>
</html>
```
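
The template's structural rules (six meta rows in order, one correct row, one row per choice, a
distinct next step in every row) can be verified mechanically. A minimal sketch with a hypothetical
`guide_problems` helper, assuming the markup matches the template exactly and `<li>` appears only in
choice lists.

```python
import re

META_ORDER = ["Standard", "Grade", "Rigor", "Learning goal", "Prerequisite standards", "Leads to"]


def guide_problems(teacher_html: str) -> list[str]:
    """Hypothetical helper: structural departures from the teacher template."""
    problems = []
    if re.findall(r'<span class="meta-label">(.*?)</span>', teacher_html) != META_ORDER:
        problems.append("meta rows missing or out of order")

    # Assumption: each item opens with exactly this tag, as in the template.
    for n, item in enumerate(teacher_html.split('<div class="item">')[1:], start=1):
        choices = item.count("<li>")  # zero for a constructed-response item
        # Body rows only: the header row starts with <th>, so it does not match.
        rows = re.findall(r"<tr[^>]*>\s*(<td.*?)</tr>", item, re.DOTALL)
        # The last cell of each row is the suggested next step.
        steps = [re.findall(r"<td[^>]*>(.*?)</td>", row, re.DOTALL)[-1].strip() for row in rows]

        if item.count('class="correct-row"') != 1:
            problems.append(f"item {n}: needs exactly one correct row")
        if choices and len(rows) != choices:
            problems.append(f"item {n}: {len(rows)} rows for {choices} choices")
        if len(set(steps)) != len(steps):
            problems.append(f"item {n}: repeated next step")
    return problems
```

The distinctness test catches only verbatim repeats; two next steps that say the same thing in
different words still need a reader.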

---

Copyright 2026 Anthropic, PBC · Copyright 2026 Learning Commons · SPDX-License-Identifier: Apache-2.0
