# Verification — k12-check-for-understanding

Read in full at Step 6, after both files are written and **before either is shown to the teacher**.
Run both gates on every item; fix any item that fails and rewrite the files before anything is
delivered. The teacher never sees this: no narration, no "I checked and found…".

**These gates run on files that already exist in `$OUTPUT_DIR`.** If you are reading this while still
composing items, you are early: finish both files, then read them back and work from that text. Once
you have written an item you know which answer you meant, so a keyed item with two correct answers
looks fine to you. That is why the gates read the item back **as text**, ask you to **write things
down**, and run **after** the files exist.

If a subagent is available, hand it only the student handout — no key, no guide, no context — and
ask it to answer each item and report every choice it can defend; a fresh reader cannot rationalize
toward the answer you meant.

---

## Gate A — exactly one defensible answer

For each multiple-choice item, take every choice in turn — distractors included — and write one line
stating **the strongest case that this choice is correct**, using only what the stem and its figure
state. "Wrong because it isn't the key" is the gate failing silently. **Write the lines into a
scratch file** (`/tmp/verify_notes.md`, not `$OUTPUT_DIR`): a case you have to type out is one you
have to actually make. Then count the choices whose case survives.

- **Exactly one** → the item passes.
- **Two or more** → unanswerable as written, usually because the key rests on a property the stem
  never named. Repairs, in order of preference: (1) **name the property in the stem** and keep the
  distractor (*"Which expression shows the number of groups times the size of each group?"* rules
  out the reversed factor order that *"Which expression matches the picture?"* leaves open);
  (2) **remove the choice**.
- **None** → either **a figure isn't described** or **the key is wrong**. If you can't tell which
  choice is correct from the stem, the choices, and the figure's `<title>`/`<desc>`, neither can a
  student who can't see the picture: give the figure the missing text and re-run the gate. If the
  key is wrong, the item needs reworking.
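
The tally can be sketched as below. This is a minimal sketch, assuming you have already written each
case and judged whether it survives; the code only counts. The name `gate_a`, the `(case, survives)`
layout, and the three-groups-of-four picture are hypothetical.

```python
def gate_a(cases: dict[str, tuple[str, bool]]) -> str:
    """Tally one item. Assumed layout: choice label -> (strongest case, survives?)."""
    # A choice with no written case has not been through the gate at all.
    missing = [label for label, (case, _) in cases.items() if not case.strip()]
    if missing:
        raise ValueError(f"no case written for: {', '.join(missing)}")

    survivors = [label for label, (_, survives) in cases.items() if survives]
    if len(survivors) == 1:
        return "pass"
    if survivors:
        return "fail: name the property in the stem, else remove the choice"
    return "fail: describe the figure, or rework the key"


# Hypothetical item: "Which expression matches the picture?" over 3 groups of 4.
picture_item = {
    "A": ("3 × 4 reads as 3 groups of 4, which is 12", True),
    "B": ("4 × 3 is also 12 and the stem fixes no factor order", True),
    "C": ("3 + 4 uses both numbers, but gives 7, not 12", False),
}
print(gate_a(picture_item))  # fail: name the property in the stem, else remove the choice
```

Refusing an empty case is deliberate: a skipped distractor would otherwise count as eliminated.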

Four recurring sources of a second defensible answer, worth checking directly:

- **Factor order is a convention, not a fact** — `a × b` and `b × a` are the same number, so both are
  defensible unless the stem says which factor names the group count.
- **Equivalent forms are one answer**: `1/2`, `0.5`, `2/4`, and `50%` are one number wearing four
  hats; if it is the key, two of them among the options means two correct answers.
- **A right verdict reached by invalid reasoning**: where choices are whole statements (*"No,
  because…"*), several can carry the correct verdict and differ only in justification, which works
  only when the stem asks the student to judge the reasoning.
- **Rounding, units, unstated precision** — a choice correct to the nearest whole unit is defensible
  against a key correct to the tenth unless the stem fixes the precision.
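
The three numeric sources above (factor order, equivalent forms, rounding) can be checked
mechanically. A minimal sketch, assuming each choice is a fraction, decimal, percent, or `a × b`
product, and that rounding is half-up on non-negative values; the helper names and sample choices
are hypothetical.

```python
import math
from fractions import Fraction
from itertools import combinations


def to_value(text: str) -> Fraction:
    """Hypothetical parser: exact value of a fraction, decimal, percent, or 'a × b'."""
    text = text.strip()
    if text.endswith("%"):
        return Fraction(text[:-1]) / 100
    if "×" in text:
        left, right = text.split("×")
        return Fraction(left.strip()) * Fraction(right.strip())
    return Fraction(text)


def equal_pairs(choices: dict[str, str]) -> list[tuple[str, str]]:
    """Pairs of labels whose choices name the same number."""
    return [
        (a, b)
        for a, b in combinations(choices, 2)
        if to_value(choices[a]) == to_value(choices[b])
    ]


def is_key_rounded(key: str, choice: str) -> bool:
    """True if `choice` is `key` to the nearest whole unit (assumes half-up, key >= 0)."""
    return to_value(choice) == math.floor(to_value(key) + Fraction(1, 2))


print(equal_pairs({"A": "1/2", "B": "0.5", "C": "2/5", "D": "50%"}))
# [('A', 'B'), ('A', 'D'), ('B', 'D')]
print(equal_pairs({"A": "3 × 4", "B": "4 × 3", "C": "7"}))  # [('A', 'B')]
print(is_key_rounded("7.3", "7"))  # True
```

A hit that involves the key is a second defensible answer unless the stem rules it out. Unit
mismatches and the verdict-versus-reasoning case still have to be read by hand.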

---

## Gate B — every distractor is a place a student's reasoning lands

The reverse of Gate A: does the error each distractor is meant to reveal actually produce that
choice? If no described reasoning reaches a distractor, it is unpickable, and the student it was
written for lands elsewhere, with no row of the interpretation guide waiting.

**First, compute the stem's actual quantities**, from the numbers as written rather than as you
intended them: first differences, ratios column by column, totals, plotted coordinates. A few lines
of `python3 -c` print the property you were not looking for; a stem usually carries the property you
chose it for and another you didn't.
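
One way to print all four kinds of quantity at once, as a sketch that assumes the stem holds a
two-column table of integers; `stem_quantities` and the sample table are hypothetical.

```python
from fractions import Fraction


def stem_quantities(xs: list[int], ys: list[int]) -> dict[str, object]:
    """Hypothetical helper: quantities of a two-column integer table, as written."""
    return {
        "x differences": [b - a for a, b in zip(xs, xs[1:])],
        "y differences": [b - a for a, b in zip(ys, ys[1:])],
        # Exact ratios as strings; None where x is 0 and the ratio is undefined.
        "y/x ratios": [str(Fraction(y, x)) if x else None for x, y in zip(xs, ys)],
        "totals": (sum(xs), sum(ys)),
        "points": list(zip(xs, ys)),
    }


# Hypothetical table, chosen for its constant ratio.
table = stem_quantities([1, 2, 3, 4], [3, 6, 9, 12])
print(table["y/x ratios"])     # ['3', '3', '3', '3']
print(table["y differences"])  # [3, 3, 3]
```

The sample table was picked for its constant ratio, but its differences are constant too, so an
additive test and a multiplicative test both report "constant" on it.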

**Then, for each row of the interpretation guide**, apply the error it names to those quantities and
state which choice it produces.

- **That row's own choice** → passes.
- **A different choice** → fails. Either the choice is wrong for that error or the row's claim is;
  fix whichever is mistaken, then check the row for the choice the error actually produced.
- **The error can't be applied to this stem** → the distractor isn't reachable. Replace it with one
  this stem can produce.
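
The row check can be sketched as below, assuming each error is written as a function of the stem's
numbers that returns `None` when it can't be applied. The `1/2 + 1/3` item, the three errors, and
all names are hypothetical, and so is the handling of a result that matches no choice.

```python
from fractions import Fraction
from typing import Callable, Optional

Stem = tuple[tuple[int, int], tuple[int, int]]  # two (numerator, denominator) pairs
Error = Callable[[Stem], Optional[Fraction]]


def gate_b_row(stem: Stem, error: Error, choices: dict[str, Fraction], claimed: str) -> str:
    """Apply one guide row's error to the stem and compare with the choice the row claims."""
    result = error(stem)
    if result is None:
        return "unreachable"
    landed = [label for label, value in choices.items() if value == result]
    if claimed in landed:
        return "pass"
    # Assumption: a result that matches no choice is also a failure.
    return f"fail: lands on {landed[0] if landed else 'no choice'}"


def add_across(stem: Stem) -> Optional[Fraction]:
    (a, b), (c, d) = stem
    return Fraction(a + c, b + d)  # adds numerators, adds denominators


def multiply(stem: Stem) -> Optional[Fraction]:
    (a, b), (c, d) = stem
    return Fraction(a * c, b * d)  # multiplies instead of adding


def add_shared_denominator(stem: Stem) -> Optional[Fraction]:
    (a, b), (c, d) = stem
    # Doubles a shared denominator; needs like denominators to apply at all.
    return Fraction(a + c, 2 * b) if b == d else None


# Hypothetical item: 1/2 + 1/3, keyed A.
stem: Stem = ((1, 2), (1, 3))
choices = {"A": Fraction(5, 6), "B": Fraction(2, 5), "C": Fraction(1, 6), "D": Fraction(1, 5)}
print(gate_b_row(stem, add_across, choices, "B"))              # pass
print(gate_b_row(stem, multiply, choices, "D"))                # fail: lands on C
print(gate_b_row(stem, add_shared_denominator, choices, "D"))  # unreachable
```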

The worked failure: totals 45, 70, 95, 120 have first differences 25, 25, 25 — constant. A distractor
reading *"the total paid does not increase by the same amount every time"* is false about that table,
so a student applying the additive test reads constant differences and picks a different choice.
Writing the differences down surfaces this; reading the distractor and nodding does not.
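
A minimal sketch of that check, using the totals above; the variable names are illustrative.

```python
totals = [45, 70, 95, 120]

# First differences: how much the total grows from one entry to the next.
diffs = [later - earlier for earlier, later in zip(totals, totals[1:])]

# The distractor claims the increase is not the same every time,
# which holds only if the differences take more than one value.
distractor_holds = len(set(diffs)) > 1

print(diffs)             # [25, 25, 25]
print(distractor_holds)  # False
```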

Constructed-response items have no distractors, so Gate B applies to the response types the guide
names: each must be one a student could actually produce on this item.

---

## After the gates

Fix what the gates found, rewrite both files, and re-run both gates on anything you changed: a
repaired stem can break a distractor that was fine before. If an item still fails, **replace it
rather than patch it again**. Both files are rewritten in place in `$OUTPUT_DIR`, so the fixed
version is the first one the teacher sees.
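
The control flow for one item might look like this sketch. The callables stand in for work you do by
hand and are hypothetical.

```python
from typing import Callable


def settle(
    item: str,
    passes_gates: Callable[[str], bool],  # hypothetical: runs Gate A and Gate B
    repair: Callable[[str], str],
    replace: Callable[[str], str],
) -> str:
    """Repair a failing item once; if it still fails, replace it."""
    if passes_gates(item):
        return item
    item = repair(item)
    while not passes_gates(item):  # re-run both gates on the changed item
        item = replace(item)  # still failing: replace rather than patch again
    return item


# Toy run: the repair does not help, so the item is replaced.
final = settle(
    "draft",
    passes_gates=lambda item: item == "new item",
    repair=lambda item: item + " (repaired)",
    replace=lambda item: "new item",
)
print(final)  # new item
```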

---

Copyright 2026 Anthropic, PBC · Copyright 2026 Learning Commons · SPDX-License-Identifier: Apache-2.0
