# Make the check as Claude slides

Use this when Step 5 found a **Slides** type. The check becomes a slide deck the teacher projects,
and the teacher guide becomes a Claude Doc.

`references/output.md` still sets the content: the items with their exact wording and order, what a
figure's description may say, the guide's sections, and the rule that no provenance appears. Its
file names, styles and HTML templates apply only when you write `.html` files.

## The deck

Create it from the Slides type with the topic as its title, then follow that type's own
instructions for writing and formatting it. Give each item its own slide: the prompt, any figure,
and the choices, large enough to read from the back of the room. Nothing else goes on the deck: no
answers and no notes for the teacher.
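
One way to keep answers off the deck is to pick out the fields a slide may show instead of deleting
the ones it may not. A minimal sketch, assuming a hypothetical `Item` record and `slide_content`
helper; these names and the sample item are made up and are not part of the Slides type.

```python
from dataclasses import dataclass
from typing import Optional


@dataclass
class Item:
    """Hypothetical shape for one check item (an assumption for this sketch)."""
    prompt: str
    choices: list[str]
    answer: str                   # teacher guide only
    look_for: str                 # teacher guide only
    figure: Optional[str] = None  # e.g. SVG markup, when the item has a figure


def slide_content(item: Item) -> dict:
    """Hypothetical helper: copy only the fields students may see."""
    slide = {"prompt": item.prompt, "choices": list(item.choices)}
    if item.figure is not None:
        slide["figure"] = item.figure
    return slide


# Made-up sample item, for illustration only.
items = [
    Item(
        prompt="Which fraction is equal to 2/4?",
        choices=["1/2", "2/3", "4/2"],
        answer="1/2",
        look_for="Students who flip the numerator and denominator.",
    ),
]
slides = [slide_content(item) for item in items]  # one slide per item, order kept
```

Listing the allowed fields means a teacher-only field added later stays off the slide by default.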

When a figure has to be exact, draw it with a short Python script (matplotlib or plain SVG). Its alt
text follows the same rule as a figure's `<desc>`: say enough to work the item, but never do the
item's work.
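
A minimal sketch of the plain SVG route, assuming a made-up item that asks which fraction point A
marks on a number line. The `number_line_svg` helper, its sizes and the description wording are
assumptions for illustration. Positions are computed from the values, so the point lands exactly on
its tick.

```python
from fractions import Fraction
from xml.sax.saxutils import escape


def number_line_svg(parts: int, point: Fraction, desc: str,
                    width: int = 800, margin: int = 60) -> str:
    """Hypothetical helper: a 0-to-1 number line cut into equal parts, with point A marked."""
    y = 80  # height of the axis; all sizes here are assumptions

    def x(value: Fraction) -> str:
        # Map a value in [0, 1] onto the drawable width.
        return f"{margin + float(value) * (width - 2 * margin):g}"

    out = [
        f'<svg xmlns="http://www.w3.org/2000/svg" viewBox="0 0 {width} 160" role="img">',
        f"<desc>{escape(desc)}</desc>",
        f'<line x1="{x(Fraction(0))}" y1="{y}" x2="{x(Fraction(1))}" y2="{y}" '
        'stroke="black" stroke-width="4"/>',
    ]
    for k in range(parts + 1):  # one tick at each end and at every cut
        tick = x(Fraction(k, parts))
        out.append(f'<line x1="{tick}" y1="{y - 14}" x2="{tick}" y2="{y + 14}" '
                   'stroke="black" stroke-width="4"/>')
    for value in (0, 1):  # label only the endpoints, so no label gives the answer
        out.append(f'<text x="{x(Fraction(value))}" y="{y + 55}" font-size="36" '
                   f'text-anchor="middle">{value}</text>')
    out.append(f'<circle cx="{x(point)}" cy="{y}" r="10" fill="black"/>')
    out.append(f'<text x="{x(point)}" y="{y - 28}" font-size="36" '
               'text-anchor="middle">A</text>')
    out.append("</svg>")
    return "\n".join(out)


# Describes what is drawn without naming the fraction.
ALT_TEXT = (
    "A number line with 0 at the left end and 1 at the right end, and three evenly spaced "
    "tick marks between them. Point A sits on the third tick mark to the right of 0."
)
svg = number_line_svg(parts=4, point=Fraction(3, 4), desc=ALT_TEXT)
```

The description gives the ticks and the position of A, so the item can be worked from the text
alone. It leaves out "fourths" and "3/4", because finding those is the item's work.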

## The teacher guide

Make it a Claude Doc, following Claude Docs' own instructions, with the sections of the teacher
template: each item word for word as it appears on its slide, its answer and interpretation table,
and what to look for. If Claude Docs isn't available, write the guide as the teacher `.html` file
instead.
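
The word-for-word rule can be checked mechanically. A minimal sketch, assuming each item's text is
already available as a plain string from both the deck and the guide; `wording_mismatches` and the
sample text are hypothetical.

```python
from itertools import zip_longest


def wording_mismatches(slide_items: list[str], guide_items: list[str]) -> list[int]:
    """Hypothetical helper: 1-based numbers of items whose wording differs."""
    def normalize(text: str) -> str:
        # Ignore line wrapping and spacing only; words and punctuation must match.
        return " ".join(text.split())

    # zip_longest pads the shorter list, so a missing item is reported too.
    pairs = zip_longest(slide_items, guide_items, fillvalue="")
    return [number for number, (slide, guide) in enumerate(pairs, start=1)
            if normalize(slide) != normalize(guide)]


# Made-up text: item 1 is only rewrapped, item 2 is reworded.
on_slides = ["Which fraction is\nequal to 2/4?", "What is 3 x 4?"]
in_guide = ["Which fraction is equal to 2/4?", "Find 3 x 4."]
print(wording_mismatches(on_slides, in_guide))  # [2]
```

Comparing by position also catches items that appear in a different order in the guide.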

## If it can't be made

If the deck can't be created or written, write both `.html` files as `references/output.md` says and
don't mention slides.
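
Together with the guide's own fallback, this leaves three possible outcomes. A minimal sketch of the
choice, assuming the two `.html` files are a student file and a teacher file; `plan_outputs` and its
labels are hypothetical, and `references/output.md` sets the real file names.

```python
def plan_outputs(deck_made: bool, docs_available: bool) -> tuple[str, str]:
    """Hypothetical helper: return (student-facing check, teacher guide) as labels."""
    if not deck_made:
        # No deck: write both files, whether or not Claude Docs is available.
        return ("student .html", "teacher .html")
    if not docs_available:
        # The deck stands; only the guide falls back to a file.
        return ("slide deck", "teacher .html")
    return ("slide deck", "Claude Doc")


print(plan_outputs(deck_made=False, docs_available=True))  # ('student .html', 'teacher .html')
```

The deck is tested first because losing it changes both outputs, while losing Claude Docs changes
only the guide.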

## Hand it over

Give the teacher the links in plain words. Don't talk about tools or formats. To revise, change only
the affected slide and the matching part of the guide.

---

Copyright 2026 Anthropic, PBC · Copyright 2026 Learning Commons · SPDX-License-Identifier: Apache-2.0
