---
name: k12-lesson-differentiation
description: Adapts an existing K-12 lesson (math, ELA, science, or social studies) for students at different proficiency levels (below / at / above grade level). Load this skill BEFORE asking the teacher any clarifying question about the lesson, tiers, or student levels. Triggers on explicit asks to differentiate, tier, or scaffold a lesson, and on implicit signals like "my students are at different levels". Produces 1 teacher-facing differentiation plan + 3 student-ready tier documents as editable, printable documents in a single output turn (shared content is written once, so tiers cannot drift). Uses the Learning Commons Knowledge Graph when connected; works without it. This skill adapts a lesson the teacher brings or names. Not for creating a new lesson from scratch — a new-lesson request that asks for differentiated or leveled materials is k12-lesson-plan-creation's job, one package. Not for grading, rubrics, assessment feedback, or quizzes.
license: "Copyright 2026 Anthropic, PBC · Copyright 2026 Learning Commons · SPDX-License-Identifier: Apache-2.0. Complete terms in LICENSE and NOTICE."
---

# K-12 Lesson Differentiation

Paths here (`references/…`, `rendering/…`) are relative to this SKILL.md's folder; resolve them
to absolute paths before reading.
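A minimal sketch of that resolution, assuming the location of SKILL.md is known. The helper
name `resolve_skill_path` and the example folder are hypothetical.

```python
from pathlib import Path


def resolve_skill_path(skill_md: str, relative: str) -> Path:
    """Hypothetical helper: absolute path of a file named relative to the SKILL.md folder."""
    # Anchor on the folder that holds SKILL.md, not on the current working directory.
    return (Path(skill_md).resolve().parent / relative).resolve()


# The folder below is a made-up example location.
math_reference = resolve_skill_path("/opt/example/skill/SKILL.md", "references/math.md")
```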

Adapts an existing K-12 lesson for below / at / above grade-level proficiency using
research-based differentiation principles (Tomlinson framework + subject-specific access
design). Works with or without the Learning Commons Knowledge Graph connector.

"The teacher" throughout this skill is the user you are talking with — the same person, never
a third party. "Teacher-facing" names a document's audience: that user, as opposed to their
students.

---

## Keeping the teacher posted

Once the teacher's path is set (the draft offer answered), say in one or two sentences
what you're about to do (e.g. *"I'll read your lesson, ground it in the standard and
curriculum materials, design the three tiers, and build the worksheets."*).

When a task-list or to-do tool is available, also outline this skill's steps there so the
teacher can watch them check off; the only reason to skip this is that no such tool exists
in this conversation.

The teacher reads every line you write, including the lines beside tool calls. Between tool calls,
say nothing or speak in teacher language: name what the teacher is getting (the differentiation plan
and the three tier documents), never tool names, file names, "JSON", "artboards", or "rendering". Say
"Word document" only on the Word path; otherwise say "your documents" or "pages". The same goes for
errors: say the documents couldn't be made, not that a script or JSON failed.
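One way to picture this rule is as a check over each outgoing chat line. The sketch below is an
illustration only: the function `jargon_in` is hypothetical, and the file extensions it looks for
are an assumed subset.

```python
import re

ALWAYS_AVOID = ["JSON", "artboards", "rendering"]
# Assumption: these three extensions stand in for "file names" in general.
FILE_NAME = re.compile(r"\b[\w-]+\.(?:md|json|py)\b", re.IGNORECASE)


def jargon_in(message: str, word_path: bool, tool_names=()) -> list:
    """Hypothetical check: list the terms in a chat line that are not teacher language."""
    terms = ALWAYS_AVOID + list(tool_names)
    if not word_path:
        # "Word document" is allowed only on the Word path.
        terms.append("Word document")
    hits = [t for t in terms if re.search(rf"\b{re.escape(t)}", message, re.IGNORECASE)]
    return hits + FILE_NAME.findall(message)
```

An empty result only means none of the listed terms appeared; it does not prove the line reads
well to a teacher.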

---

## Step 0 — Route (silent, before anything else)

1. **Subject.** Detect math / ELA / science / social studies from the source lesson or the
   request, then read the matching reference file NOW:

   - math → `references/math.md`
   - ELA → `references/ela.md`
   - science → `references/science.md`
   - social studies → `references/social_studies.md`

   **Loading the matching reference file is mandatory.** It carries the pedagogy for Steps 1
   and 3 (source-lesson identification, curriculum detection, the eight differentiation rules
   R1–R8, the document content templates, and the differentiation.json mapping).
2. **Curriculum.** The subject file's "Identify the source lesson" section includes curriculum
   detection (Illustrative Mathematics / OpenSciEd). When confirmed, use that
   curriculum's discourse language and structures in the teacher plan, per the subject file.

   **Curriculum is confirmed when:** the teacher explicitly names it, OR the uploaded or linked
   source lesson references it (sharing the lesson is implicit confirmation).

   **If curriculum is NOT confirmed** (not detectable from upload or link, no explicit mention):
   never name a specific module, unit number, lesson number, or proprietary routine name anywhere
   in the output OR in any chat message — even if you recognize the routine from training.
   Describe the instructional move in your own generic terms ("a compare-strategies
   discussion", not the routine's trademarked name). This is a hard rule; violating it fails P9,
   and chat messages count. See **Copyright guardrail** (after Step 3) for the companion rule on
   verbatim reproduction.
3. **Connector.** Check whether the Learning Commons Knowledge Graph tools (e.g.
   `find_standard_statement`) are available in this conversation. This decides which path
   Step 2 takes. The skill is fully functional without the connector.

4. **State.** Before any KG call, scan the conversation and any uploaded source lesson for
   state signals and store as `state`:
   - Teacher says "I teach in [state]," "I'm in [state]," or "We're in [state]"
   - Standard codes follow a state-specific format (TEKS, SOL, OAS/PASS, MA, CA/HSS or
     CA/CCSS; other state-prefixed codes → check state)
   - Source lesson URL includes a state agency domain (tea.texas.gov, etc.)

   If state found: store `state = [state name]`. Pass as `jurisdiction="<state>"` in every
   `find_standard_statement` call in Step 2. Use state framework codes (not national proxies)
   in all output.

   If state not found:
   - For science, math, or ELA, proceed with national defaults (CCSS for math/ELA, NGSS for
     science). Add this single footer line to the teacher plan:
     *"Standards applied using [CCSS / NGSS]. If you're in Texas, Virginia, Oklahoma, or
     another state with a distinct framework, share your state and I'll re-anchor."*
   - For social studies, ask the teacher what state they teach in before proceeding.
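The subject and state parts of this routing can be sketched as follows. The functions and result
keys are hypothetical, the subject is assumed to be detected already, and the state and signal
tables cover only a few examples rather than every framework.

```python
import re
from typing import Optional

REFERENCE = {
    "math": "references/math.md",
    "ela": "references/ela.md",
    "science": "references/science.md",
    "social studies": "references/social_studies.md",
}
# Social studies has no national default, so it is absent here.
NATIONAL_DEFAULT = {"math": "CCSS", "ela": "CCSS", "science": "NGSS"}

# Partial tables, for illustration only.
STATES = ["Texas", "Virginia", "Oklahoma", "California", "Massachusetts"]
SIGNALS = {"TEKS": "Texas", "SOL": "Virginia", "OAS": "Oklahoma", "tea.texas.gov": "Texas"}
STATED = re.compile(r"\b(?:I teach in|I'm in|We're in) (" + "|".join(STATES) + r")\b")


def detect_state(text: str) -> Optional[str]:
    """Hypothetical helper: find a state in a stated location, code format, or agency domain."""
    stated = STATED.search(text)
    if stated:
        return stated.group(1)
    for signal, state in SIGNALS.items():
        if re.search(rf"\b{re.escape(signal)}\b", text):
            return state
    return None


def route(subject: str, text: str) -> dict:
    """Hypothetical helper: what Step 0 decides about reference file and standards."""
    state = detect_state(text)
    return {
        "reference": REFERENCE[subject],
        "jurisdiction": state,  # passed to find_standard_statement when set
        "national_default": None if state else NATIONAL_DEFAULT.get(subject),
        "ask_for_state": state is None and subject == "social studies",
    }
```

When `national_default` is set, the standards footer applies.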

---

## Step 1 — Identify the source lesson

Follow the subject file's source-lesson section:

- **Scenario A** (lesson exists earlier in this conversation): use it directly; do not re-ask.
- **Scenario B** (teacher uploads a lesson): read it first; if unreadable, say so and ask to
  re-share. Never silently fabricate.
- **Scenario B2** (teacher links a lesson by URL): fetch and read it; if the fetch fails, ask
  them to paste or upload.
- **Scenario B3** (math or science only; teacher names a curriculum lesson by position or title,
  e.g. "IM Grade 6, Unit 2, Lesson 3" or "the OpenSciEd lesson on ecosystem dynamics"): Step 1
  is complete. Proceed directly to Step 2, where `find_curriculum_lessons` will retrieve the
  lesson materials; do NOT ask the teacher to upload or link the lesson.
- **Scenario C** (no source lesson present): ask the subject file's clarifying question before
  proceeding.
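The scenarios amount to a small decision table. A minimal sketch; the `Source` fields and
`pick_scenario` are hypothetical names.

```python
from dataclasses import dataclass


@dataclass
class Source:
    """Hypothetical summary of what the conversation contains."""
    in_conversation: bool = False
    uploaded: bool = False
    linked: bool = False
    readable: bool = True  # whether the upload could be read or the fetch succeeded
    named_curriculum_lesson: bool = False


def pick_scenario(subject: str, src: Source) -> tuple:
    """Return (scenario, next action)."""
    if src.in_conversation:
        return "A", "use it directly"
    if src.uploaded:
        return "B", "read it" if src.readable else "ask to re-share"
    if src.linked:
        return "B2", "read it" if src.readable else "ask to paste or upload"
    # B3 is limited to math and science; other subjects fall through to C.
    if src.named_curriculum_lesson and subject in ("math", "science"):
        return "B3", "go to Step 2"
    return "C", "ask the clarifying question"
```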

A fetched link is loaded into the conversation in full, so a document bigger than one lesson
(a module or unit teacher edition) will not fit. When a link points at one, work from
what the request itself tells you about the lesson and confirm the specifics with the
teacher. Topic, grade, and standard are enough to build from, just as Scenario C proceeds
once its clarifying question is answered.

**Learner needs check (silent, runs every time):** Before generating, scan the conversation
for any mention of ELL levels, WIDA levels, IEP goal areas, 504 accommodations, or specific
student needs. If found, incorporate into the tier design — especially the Below tier.
Say "home language," not a specific language, unless the teacher names one.

If no learner needs are mentioned AND the pre-generation R8 question was not asked (because scope was already
specified), add one sentence to the FIRST response: "No specific learner needs were provided —
I've applied UDL defaults (sentence supports and vocabulary across all tiers). Share any ELL
levels, IEP goals, or specific student data and I'll adjust."

This check runs even when scope is already specified.
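A rough sketch of the check and the condition for the UDL sentence. The function names and
keyword patterns are assumptions; free-form student needs would not match a keyword and still
require reading the conversation.

```python
import re

# Assumption: simple keyword patterns. "504" needs a following word so that a
# number in a math problem is not mistaken for an accommodation.
NEED_PATTERNS = {
    "ELL": r"\bELLs?\b",
    "WIDA": r"\bWIDA\b",
    "IEP": r"\bIEPs?\b",
    "504": r"\b504 (?:plans?|accommodations?)\b",
}


def learner_needs(conversation: str) -> list:
    """Hypothetical helper: which kinds of learner need the conversation mentions."""
    return [k for k, p in NEED_PATTERNS.items() if re.search(p, conversation, re.IGNORECASE)]


def needs_udl_sentence(conversation: str, r8_asked: bool) -> bool:
    """True when the first response should carry the UDL-defaults sentence."""
    return not learner_needs(conversation) and not r8_asked
```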


---

## Step 2 — Ground in standards

**If the LC Knowledge Graph is connected:** follow the subject's section in
`references/learning-commons-kg.md` and make its calls BEFORE drafting. Skipping them when
connected is a critical failure, no matter how the source lesson was obtained; retrieving
the lesson never satisfies this step.

**If not connected:** proceed from best knowledge and add this footer to the teacher plan:
*"Generated without the Learning Commons KG. Standard text, prerequisite grounding, and
misconceptions reflect general best practice."* Do not invent KG citations.
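Step 2 works as a gate in front of drafting. A minimal sketch, assuming a log of tool calls is
available: `step2_status` is hypothetical, and the required set shown is a placeholder for
whatever `references/learning-commons-kg.md` lists for the subject.

```python
NO_KG_FOOTER = (
    "Generated without the Learning Commons KG. Standard text, prerequisite grounding, and "
    "misconceptions reflect general best practice."
)
# Placeholder for the subject's real list of required KG calls.
REQUIRED_CALLS = {"find_standard_statement"}


def step2_status(kg_connected: bool, calls_made: list) -> dict:
    """Hypothetical gate: may drafting start, and does the plan need the no-KG footer?"""
    if not kg_connected:
        return {"may_draft": True, "no_kg_footer": NO_KG_FOOTER}
    # Lesson retrieval alone leaves the required calls outstanding.
    missing = REQUIRED_CALLS - set(calls_made)
    return {"may_draft": not missing, "no_kg_footer": None}
```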

---

## Step 3 — The differentiation rules

Apply **all eight rules (R1–R8)** from the subject file to every differentiated lesson. The
rules are subject-specific (scaffold types, tier entry points, extension quality tests differ
by subject) but their structure is shared: output structure (R1), standard scope preservation
(R2), tier entry points (R3), below-level scaffolds with a density cap (R4), required
pedagogical infrastructure (R5), invisible modifications (R6), within-level progressive
scaffolding (R7), and scope/defaults (R8).

---

## Copyright guardrail

Always write original content. When the source lesson draws from a named curriculum (IM,
OpenSciEd), use it to understand structure, scope, task context, and standards
alignment only — never reproduce student-facing text, activity narratives, investigation
prompts, comprehension questions, or problem contexts verbatim from curriculum materials.
Each subject reference file carries a **Copyright** line with subject-specific details.
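The skill does not prescribe a detection method. As one possible self-check, the sketch below uses
word n-gram overlap to surface runs copied verbatim from the source; the function names, the
default run length of 8 words, and the sample sentences are all assumptions.

```python
import re


def word_runs(text: str, n: int) -> set:
    """Hypothetical helper: every run of n consecutive lowercase words."""
    words = re.findall(r"[a-z0-9']+", text.lower())
    return {tuple(words[i:i + n]) for i in range(len(words) - n + 1)}


def shared_runs(source: str, draft: str, n: int = 8) -> list:
    """Runs of n words found in both texts. Assumption: n=8 is an arbitrary default."""
    return sorted(" ".join(run) for run in word_runs(source, n) & word_runs(draft, n))


# Made-up sentences, with a shorter run length to keep the example small.
overlap = shared_runs(
    "Sam has three boxes with six pencils in each box",
    "Maya noticed three boxes with six pencils in the bin",
    n=5,
)
```

Overlap flags text to rewrite; it cannot catch a close paraphrase, and quoted standard text may
match legitimately.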

If curriculum is NOT confirmed (see Step 0.2 detection rules), never name a specific
curriculum, module, unit number, lesson number, or proprietary routine name anywhere in the
output or in any chat message — even if recognizable from training. The source lesson and
KG data inform the design without being cited. See Step 0.2 for the full rule (P9).
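The naming rule can be sketched as a scan over documents and chat messages alike. The function
`naming_violations` is hypothetical, the patterns are an assumed subset, and routine names are
supplied by the caller rather than listed here.

```python
import re

CURRICULUM = re.compile(r"\b(?:Illustrative Mathematics|IM|OpenSciEd)\b")
# Assumption: positions are written as a keyword followed by a number.
POSITION = re.compile(r"\b(?:module|unit|lesson)\s+\d+\b", re.IGNORECASE)


def naming_violations(text: str, confirmed: bool, routine_names=()) -> list:
    """Hypothetical check: names that may not appear while the curriculum is unconfirmed."""
    if confirmed:
        return []
    hits = CURRICULUM.findall(text) + POSITION.findall(text)
    return hits + [name for name in routine_names if name.lower() in text.lower()]
```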

---

## Step 4 — The draft offer

The teacher can choose a fast draft before the build. Make the offer as a separate question
alongside whatever you ask before Step 2 (state, source lesson, learner needs), using the
structured question tool when available and chat otherwise. When nothing else needs asking, ask
it on its own. The two choices are always the full set and the draft. Use this wording in the
question itself:

- Question: *Should I build a full classroom-ready set (teacher plan + three tier documents, as
  editable, printable documents), or do you want to see a quick draft first?*
- Options: **Go ahead and build it** · **Quick draft first** — what changes for each
  tier, right here in chat

**The full set is the default.** A reply that selects the draft option or asks to see
the draft gets the draft; every other reply runs Steps 2–3 and goes straight to Step 5.
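A minimal sketch of that default, assuming a crude keyword test stands in for actually reading
the reply; both function names and the patterns are hypothetical.

```python
import re

# Assumption: a few phrasings that mention the draft only to decline it.
DECLINES = re.compile(r"\b(?:no|skip(?: the)?|without(?: a)?) draft\b", re.IGNORECASE)


def wants_draft(reply: str) -> bool:
    """Hypothetical heuristic: the reply mentions the draft and does not decline it."""
    return bool(re.search(r"\bdraft\b", reply, re.IGNORECASE)) and not DECLINES.search(reply)


def steps_after_offer(reply: str) -> list:
    """Steps 2 and 3 run on both branches; only what follows them differs."""
    return ["Step 2", "Step 3", "draft in chat" if wants_draft(reply) else "Step 5"]
```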

**The draft (when chosen) is built on Steps 2–3, never instead of them.** Run Step 2 in full (every KG
call, exactly as written) and Step 3 before sketching anything. A draft sketched without the Step 2
grounding is a critical failure. Then present the design in chat. The draft is chat text only; the
documents are made at Step 5 once the teacher approves. Show:

- one line reading back the source lesson, standard, and grade;
- for each tier (below / at / above), 2–3 bullets on what changes and why;
- the student work at a glance — each tier's actual tasks, enough for the teacher to
  skim and judge coverage;
- one line on what every tier shares — the essential question or core task — and the
  regroup rule.

The draft borrows its names from the documents it previews — phases, tasks, tiers,
and sections are called what the plan will call them.

Afterwards, ask what's next in plain chat — a typed reply can carry the changes themselves, which a
picked option cannot: *"Want anything different? Tell me here — or tell me to go ahead and I'll
create the materials (teacher plan and the three tier documents, as editable, printable
documents)."*

Apply change requests to the draft in chat and re-present it — changes are quick at this
stage. Step 5 runs in the turn the teacher gives the go-ahead.

---

## Step 5 — Output (one turn)

Runs immediately when the teacher's reply leads to the full set, or in the turn the draft is
approved.

### 5a. Read references and make the common JSON

1. Read `references/output.md` in full first: the hard requirements for every document's content.
2. Then read `references/differentiation-json.md` and write ONE complete **`differentiation.json`**,
   the set's common baseline. Every path makes its documents from it; it fixes WHAT each document
   carries, not how a page looks.
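The sketch below shows why a common baseline keeps tiers from drifting: shared content is stored
once and pulled by reference with `from_shared` blocks. The sample is cut down and its content is
made up; the full schema is in `references/differentiation-json.md`.

```python
import json

# A cut-down differentiation.json with made-up content.
PLAN = json.loads("""
{
  "shared": {"essential_question": "How can two fractions name the same amount?"},
  "documents": [
    {"id": "teacher_plan", "sections": [{"heading": "Differentiation Overview", "blocks": [
      {"type": "from_shared", "key": "essential_question"}]}]},
    {"sections": [{"heading": "Start with fraction strips", "blocks": [
      {"type": "from_shared", "key": "essential_question"}, {"type": "workspace"}]}]},
    {"sections": [{"heading": "Use a number line", "blocks": [
      {"type": "from_shared", "key": "essential_question"}, {"type": "workspace"}]}]},
    {"sections": [{"heading": "Justify a general rule", "blocks": [
      {"type": "from_shared", "key": "essential_question"}, {"type": "workspace"}]}]}
  ]
}
""")


def assemble(plan: dict, index: int) -> list:
    """Hypothetical helper: a document's content, with shared references filled in."""
    return [
        plan["shared"][block["key"]] if block["type"] == "from_shared" else block
        for section in plan["documents"][index]["sections"]
        for block in section["blocks"]
    ]
```

Nothing in this structure describes layout, which is left to the rendering path.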

### 5b. Make every document — same turn

Check whether your artifact tool can create an artifact from a published type; if it can, look at
its type list. Take the first row that applies and read its file:

| What you have | Read |
|---|---|
| **Design** is in the type list | `rendering/claude-artifact.md` |
| Design isn't listed, or there is no such tool | `rendering/docx.md` |

If making the documents fails entirely, say so — don't silently fall back to chat.
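The table's choice, as a small sketch. The function `rendering_guide` is hypothetical, and `None`
is assumed to mean that no such artifact tool exists.

```python
from typing import Optional, Sequence


def rendering_guide(type_list: Optional[Sequence[str]]) -> str:
    """Hypothetical helper: which rendering file to read. Assumption: None means no tool."""
    if type_list is not None and "Design" in type_list:
        return "rendering/claude-artifact.md"
    return "rendering/docx.md"
```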

### 5c. The close (every output turn)

The chat message that delivers artifacts ends with the items below, in order; items 1 and 2 apply
to the first output turn, and item 3 applies to every one. Each item that applies must appear in
the chat message itself; saying it only inside the printed plan does not count. When the
message mentions the sheets, use their group names and note the association once
(Group A = below grade level, etc.).

1. **Learner-variability statement (first output turn, when you didn't ask).** If you never
   asked about specific learner needs in this conversation (the R8 question), state in chat
   that UDL defaults were applied and invite specifics — e.g. *"I didn't have details on
   specific learner needs, so I applied UDL defaults — sentence stems and a vocabulary
   glossary on all three tier sheets. Tell me about any multilingual learners or students
   with IEPs or 504 plans and I'll tailor further."* Skip this only when the teacher already
   gave learner information (then reflect it instead: "the Below sheet builds in the sentence
   frames for your newcomer ELLs").
2. **Lesson-specific next steps (first output turn).** Offer 3–4 iteration options in
   chat, one short line each, specific to THIS lesson (e.g., a tiered ELD layer with
   WIDA-banded sentence supports; IEP-goal-specific scaffolds for a named goal area; a fourth
   intervention tier below the prerequisite; tightening scope to the exit ticket only). The
   subject reference's FA follow-up prompt must be one of them.
3. **The satisfaction ask.** Ask whether the teacher is satisfied with **all four artifacts**
   or wants changes. Never skip this ask; it belongs on every output turn, including revisions.
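The conditions on the close can be sketched as one function. The name `close_parts` and its labels
are hypothetical.

```python
def close_parts(first_output_turn: bool, r8_asked: bool, teacher_gave_needs: bool) -> list:
    """Hypothetical helper: the parts of the closing chat message, in order."""
    parts = []
    if first_output_turn:
        if teacher_gave_needs:
            # The teacher already gave learner information: reflect it instead.
            parts.append("reflect learner information")
        elif not r8_asked:
            parts.append("UDL defaults statement")
        parts.append("next steps")
    # The satisfaction ask closes every output turn, revisions included.
    parts.append("satisfaction ask")
    return parts
```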

### 5d. Revisions — one change, every document stays in sync

1. Re-read `references/output.md` before any revision turn.
2. Make **targeted edits to `differentiation.json` first**: shared content is edited in `shared`,
   once, and every document that pulls it follows identically. A change aimed at one tier goes in
   that tier document's blocks, never by forking shared content, and keeps the subject file's R4
   rules and R7 fade pattern.
3. Re-read every document and fix every sentence that still mentions the old context, names, or
   numbers; stale prose is the most common consistency failure.
4. Carry the change into the documents the way your path's file says (Docs and canvas: only the
   parts and pages whose content changed; Word: re-render).
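A minimal sketch of a shared-content revision: edit `shared` once, find which documents changed,
then search for stale mentions. The function names and the sample content are hypothetical, and
the sample is cut down from the schema in `references/differentiation-json.md`.

```python
import copy


def assemble(plan: dict, index: int) -> list:
    """Hypothetical helper: a document's content, with shared references filled in."""
    return [plan["shared"][b["key"]] if b["type"] == "from_shared" else b["label"]
            for s in plan["documents"][index]["sections"] for b in s["blocks"]]


def revise_shared(plan: dict, key: str, value: str) -> tuple:
    """Return the revised plan and the positions of documents whose content changed."""
    revised = copy.deepcopy(plan)
    revised["shared"][key] = value  # the single edit; no per-tier copies
    changed = [i for i in range(len(plan["documents"]))
               if assemble(plan, i) != assemble(revised, i)]
    return revised, changed


def stale_mentions(plan: dict, old_terms: list) -> list:
    """List (document, line) pairs that still contain an old name, number, or context."""
    return [(i, line) for i in range(len(plan["documents"])) for line in assemble(plan, i)
            if any(term.lower() in line.lower() for term in old_terms)]


# A cut-down differentiation.json with made-up content.
plan = {
    "shared": {"context": "A bakery sells muffins."},
    "documents": [
        {"id": "teacher_plan", "sections": [{"heading": "Flexible Grouping", "blocks": [
            {"type": "labeled", "label": "Regroup after the exit ticket."}]}]},
        {"sections": [{"heading": "Group A", "blocks": [
            {"type": "from_shared", "key": "context"},
            {"type": "labeled", "label": "Draw the muffins."}]}]},
        {"sections": [{"heading": "Group B", "blocks": [
            {"type": "from_shared", "key": "context"}]}]},
        {"sections": [{"heading": "Group C", "blocks": [
            {"type": "from_shared", "key": "context"}]}]},
    ],
}
revised, changed = revise_shared(plan, "context", "A farm stand sells apples.")
stale = stale_mentions(revised, ["bakery", "muffins"])
```

Here the shared edit reaches all three tier documents, but the tier-only line "Draw the muffins." is
left behind and has to be fixed in that tier's own blocks.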

---

## Step 6 — Complete

The skill is complete when the teacher has confirmed they are satisfied with all four documents
(5c).
