# `differentiation.json` — the common baseline for all four documents (every path)

Written at Step 5a on EVERY path, before any document exists. It fixes WHAT the set contains: the
teacher plan and the three tier documents, every task, scaffold, answer space, vocabulary item and
teacher note, and the exact wording of anything that appears in more than one document. As a result
the plan and the tiers cannot disagree, and R6 (same context, same core tasks across tiers) holds by
construction, whichever way the documents are made. The Word path renders the file block by block;
on the other paths, Claude Docs and Design pages are made from it.

Its block types are a content inventory, not a layout:

- `workspace`: "room to write here"
- `callout`: "this is a task / a note / a support / the standard"
- `fill_table`: "students fill in a grid"
- `fill_in`: "a blank in a sentence"
- `cards`: "parallel items"
- `group`: "these stay together"
- `page_break`: "a new page starts"

On the canvas, render each however serves the page; whatever this file says the renderer does by
itself (sizing writing space, row heights) is yours to do there. The content rules in
`references/output.md` and the subject file's document templates apply in full.

## What the file holds

The JSON holds a top-level `theme`, a `shared` block (content registered once) and a `documents[]`
array of four entries, each authored as free-form `sections` of `blocks`. Anything that appears in
more than one document (the standard, the task set, the exit ticket, vocabulary, sentence supports,
misconceptions) is registered once in `shared` under a key you choose and pulled into each document
with `{"type": "from_shared", "key": …}`, so the plan and the tiers cannot drift apart.

A section's `heading` is its title; a block's `label` is a short lead-in. A label that repeats its
section's heading prints the same words twice, so put the task's name in one of them, not both.
Never re-type lesson content into a document from memory: every document is made from this file,
and every later content change goes into it first (SKILL.md 5d).
`references/example_differentiation.json` is a filled-in worked example.
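
A minimal sketch of why registering content once prevents drift: both documents hold only a key, so
one edit to `shared` reaches both. The task wording, the section headings and the `pulled_content`
helper are hypothetical, and the file is trimmed to two documents; this is not the renderer's code.

```python
# Hypothetical, trimmed lesson: only the shared / from_shared shape comes from this file.
lesson = {
    "shared": {"t1": "Shade 3/4 of the bar."},
    "documents": [
        {"id": "teacher_plan", "sections": [
            {"heading": "Tasks", "blocks": [{"type": "from_shared", "key": "t1"}]},
        ]},
        {"id": "worksheet_group_a", "sections": [
            {"heading": "Practice",
             "blocks": [{"type": "from_shared", "key": "t1", "label": "1"}]},
        ]},
    ],
}


def pulled_content(lesson):
    """Hypothetical helper: map each document id to the shared values it pulls in."""
    return {
        doc["id"]: [
            lesson["shared"][block["key"]]
            for section in doc["sections"]
            for block in section["blocks"]
            if block["type"] == "from_shared"
        ]
        for doc in lesson["documents"]
    }


# A later content change goes into `shared` once; no document is edited.
lesson["shared"]["t1"] = "Shade 3/4 of the bar. Explain how you know."
pulled = pulled_content(lesson)
```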

## Write the complete `differentiation.json` (same turn)

Write ONE `differentiation.json` in the working folder (on the Word path the render command copies
it beside the documents). It has three top-level parts:

- A `theme`.
- The **`shared` block** (write this FIRST): the identity fields, the standard verbatim, each tier
  task under its own key (`t1`, `t2`, …), the exit ticket, and composed blocks for vocabulary,
  sentence supports, and misconceptions. It also holds `anchor_activity` (the early-finisher task in
  student-facing second person, directions only, no rationale) and `reflect_prompt` (the closing
  reflective question).
- A `documents` array with 4 entries: `{"id": "teacher_plan", "audience": "teacher", …}` plus
  `worksheet_group_a`, `worksheet_group_b` and `worksheet_group_c`, each with
  `"audience": "student"`. Each document's `sections` follow the subject file's document content
  templates.
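
A rough skeleton of that top-level shape, before any section is filled in. Every `<…>` value is a
placeholder. The theme color, the key names `vocabulary`, `sentence_supports` and `misconceptions`,
and the `document` helper are this example's own choices.

```python
import json


def document(doc_id, audience):
    """Hypothetical helper: an empty document entry."""
    return {"id": doc_id, "audience": audience, "eyebrow": "<eyebrow>",
            "title": "<title>", "meta": "<meta>", "sections": []}


# `shared` is written first. Placeholder values stand in for real lesson content.
shared = {
    "subject": "<subject>",
    "grade": "<grade>",
    "standard_code": "<code>",
    "standard_text": "<the standard, verbatim>",
    "t1": "<task 1>",
    "t2": "<task 2>",
    "exit_ticket": "<exit ticket prompt>",
    # Key names for the composed blocks; any names you choose work.
    "vocabulary": {"type": "table", "rows": [["<term>", "<definition>"]]},
    "sentence_supports": [{"type": "paragraph", "text": "<starter>"}, {"type": "workspace"}],
    "misconceptions": {"type": "table", "headers": ["<col 1>", "<col 2>"], "rows": [["", ""]]},
    "anchor_activity": "<directions only, second person>",
    "reflect_prompt": "<closing reflective question>",
}

lesson = {
    "theme": {"primary": "#1F4E79"},  # sample color
    "shared": shared,
    "documents": [document("teacher_plan", "teacher")]
    + [document(f"worksheet_group_{tier}", "student") for tier in "abc"],
}

# The text that would be saved as differentiation.json.
text = json.dumps(lesson, indent=2, ensure_ascii=False)
```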

**Schema.** The complete field skeleton, with one entry for each block type. It is sufficient on its
own; do not read any other file for the schema:

```
theme: {primary: "#…"}
shared:
  subject, grade, standard_code, standard_text        (required identity)
  duration?
  <any key you choose>: string
                      | block | block[]
                      | {teacher: …, student: … or null, stimulus?: block[]}
  (only `standard` is special — it assembles standard_code+standard_text)
documents[]: {id: teacher_plan|worksheet_group_a|worksheet_group_b|worksheet_group_c,
              audience: teacher|student, eyebrow, title, meta, orientation?: landscape,
              sections[]: {heading, blocks[]}}
  block types:
    {type: from_shared, key, label?}
    {type: labeled, label, text} | {type: paragraph, text}
    {type: callout, kind: special|student-task|teacher-note|student-note, label, text}
    {type: h2, text} | {type: h3, text} | {type: list, label?, ordered?, items[]}
    {type: checklist, label?, items[]} | {type: fill_in, label?, size: short|med|long}
    {type: phase_header, name, minutes}   (science teacher plan; supported by all renderers)
    {type: table, headers[]?, rows[[]], empty_row_height_pt?}
    {type: fill_table, headers[], blank_rows: int, row_height_pt?}
    {type: number_line, min, max, ticks?, marks[]?}
    {type: source_card, title, author?, date?, origin?, excerpt}
    {type: cards, items[{title, text}]} | {type: workspace, size: small|med|large, height_pt?}
    {type: group, blocks[]} | {type: columns, left[], right[]} | {type: page_break}
```
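
The skeleton can be read as a table of required fields per block type. A minimal sketch of such a
check, assuming a field without `?` is required, except `workspace.size`, treated here as optional
because `workspace` has a grade-banded default. `REQUIRED` and `problems` are hypothetical names,
and the renderer may validate differently.

```python
# Assumption: fields without "?" in the skeleton are required (workspace.size excepted).
REQUIRED = {
    "from_shared": {"key"}, "labeled": {"label", "text"}, "paragraph": {"text"},
    "callout": {"kind", "label", "text"}, "h2": {"text"}, "h3": {"text"},
    "list": {"items"}, "checklist": {"items"}, "fill_in": {"size"},
    "phase_header": {"name", "minutes"}, "table": {"rows"},
    "fill_table": {"headers", "blank_rows"}, "number_line": {"min", "max"},
    "source_card": {"title", "excerpt"}, "cards": {"items"}, "workspace": set(),
    "group": {"blocks"}, "columns": {"left", "right"}, "page_break": set(),
}


def problems(blocks):
    """Hypothetical check: report unknown types and missing fields, including nested blocks."""
    found = []
    for block in blocks:
        kind = block.get("type")
        if kind not in REQUIRED:
            found.append(f"unknown type: {kind}")
            continue
        for field in sorted(REQUIRED[kind] - set(block)):
            found.append(f"{kind} is missing {field}")
        # group nests blocks under `blocks`; columns under `left` and `right`.
        for child in ("blocks", "left", "right"):
            found.extend(problems(block.get(child, [])))
    return found


report = problems([
    {"type": "group", "blocks": [{"type": "labeled", "label": "Hint"}, {"type": "workspace"}]},
    {"type": "bullet"},
])
```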

A document may carry `"orientation": "landscape"` for a wide handout (absent = portrait). The Word
renderer ignores the field; Design pages are laid out in the orientation it names.

**`shared` is a content registry.** Register each tier task under its own key (`t1`, `t2`, …), the
exit ticket as `exit_ticket`, and any other content that appears on more than one document under
keys you choose. A key's value can be a string, a composed block (a vocabulary `table`, a
misconceptions `table`, sentence-support text with its writing space), or a faceted object
`{teacher: …, student: …, stimulus?: [blocks]}`. A faceted object renders by audience:

- On a **student** page: the `student` facet, then any `stimulus` blocks.
- On the **teacher** page: any `stimulus` blocks first, then the teacher facet as plain script, then
  the student facet as one "Students see" line.

Key names carry no special rendering; compose vocabulary, misconceptions, and sort buckets as blocks
yourself (`references/example_differentiation.json` shows each pattern).
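
A small sketch of the two facet orders, useful when making canvas pages by hand. It handles a value
whose two facets are both strings; `facet_blocks`, the blocks it builds for the facets, and the task
content are hypothetical.

```python
def facet_blocks(value, audience):
    """Hypothetical helper: expand a faceted shared value into blocks, in render order."""
    stimulus = value.get("stimulus", [])
    student = value["student"]
    if audience == "student":
        lead = [{"type": "paragraph", "text": student}]
        return lead + stimulus
    # Teacher page: stimulus, then the script, then one "Students see" line.
    blocks = stimulus + [{"type": "paragraph", "text": value["teacher"]}]
    blocks.append({"type": "labeled", "label": "Students see", "text": student})
    return blocks


t1 = {  # hypothetical task content
    "teacher": "Listen for students counting segments rather than tick marks.",
    "student": "Mark 3/4 on the number line.",
    "stimulus": [{"type": "number_line", "min": 0, "max": 1, "ticks": 4}],
}

student_order = [b["type"] for b in facet_blocks(t1, "student")]
teacher_order = [b["type"] for b in facet_blocks(t1, "teacher")]
```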

Keep writing tight; no emoji in JSON content (what a canvas page adds around it is the canvas's
business). The density rules in `references/output.md` are hard requirements for every text field.

**Which block when** — pick by what the content *is*, not how it should look:

| Block | Use it for |
|---|---|
| `callout` `kind: special` | The one anchoring fact per artifact — the target standard. Typically once. |
| `callout` `kind: student-task` | Any task students do: anchor task, exit ticket prompt, a tier task shown in the plan. |
| `callout` `kind: teacher-note` | An aside the teacher reads but does not say aloud: conferring moves, a watch-for. |
| `callout` `kind: student-note` | A reminder students read on their worksheet: a hint card, a key fact. (A sentence support students write from is plain text near its task, not a callout.) |
| `list` `ordered: true` | A numbered sequence — the problem set, procedure steps. Unordered otherwise. |
| `list` with `label` | A titled enumeration — several discrete items under one label. |
| `cards` | 2–4 parallel items of roughly equal length — tier summaries, sort buckets. Never for long or unbalanced items. |
| `table` (no `headers`) | Term/definition pairs, label/value reference rows. |
| `table` with `headers` | Real tabular data with column labels (per-tier scaffolds, misconceptions). |
| `number_line` | A drawn number line (`min`, `max`, `ticks`, optional `marks`). `ticks` omitted defaults to 10 evenly spaced segments; `ticks: 0` draws a bare line with only the `min`/`max` end labels and no tick marks, for students to partition themselves. |
| `workspace` | Student writing space; `size: small\|med\|large` or grade-banded default. |

**The tier documents.** The three tier documents (in the same `documents` array) differ ONLY in
their scaffolding and extension blocks (R6). **Every tier document pulls task text with
`from_shared` blocks; never re-type, reword, or split task text into a document's own blocks.**
Reworded tasks drift apart in revision, while shared ones keep the plan and all three tiers
verbatim-consistent. Each task has its own `shared` key, pulled one at a time so scaffolds sit with
their task: `{"type": "from_shared", "key": "t1", "label": "1"}` renders Task 1 as a numbered item.
Follow each task, and every other prompt students answer (the exit ticket, Reflect, If you finish
early, a tier-only extension), with a `workspace` block.

The order within the section is strict. For each task N: at most ONE scaffold block for task N
(merge multiple supports into one labeled block; never two "Before Task N" blocks), then the task
via its key. A scaffold must NEVER appear after its target task, and nothing sits between a scaffold
and its task. That is how the R7 fade pattern is expressed: Task 1 gets a scaffold block, Task 2's
is lighter, later tasks have none.

A tier-only task (the Above extension, an Above-only sub-question) is its own headed block, never an
edit to shared task text. Below-tier scaffolds follow R4; the Above-tier extension passes R7's
quality test. Asset framing rules (`references/output.md`) apply to every student-facing block.
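
These ordering rules reduce to two adjacency checks, sketched here against a fading section. The
sketch assumes a scaffold is a `labeled` block whose label is exactly "Before Task N" and that the
section is flat (no `group` nesting); it covers shared prompts only, not tier-only extensions. The
scaffold text and `order_errors` are hypothetical.

```python
import re

PROMPT_KEY = re.compile(r"t\d+|exit_ticket|reflect_prompt|anchor_activity")
SCAFFOLD = re.compile(r"Before Task (\d+)")  # assumed label convention


def order_errors(blocks):
    """Hypothetical check: scaffold N directly precedes task N; prompts get a workspace."""
    errors = []
    for i, block in enumerate(blocks):
        nxt = blocks[i + 1] if i + 1 < len(blocks) else {}
        match = SCAFFOLD.fullmatch(block.get("label", ""))
        # Catches a late scaffold, a doubled scaffold, and anything wedged in between.
        if block["type"] == "labeled" and match:
            if (nxt.get("type"), nxt.get("key")) != ("from_shared", f"t{match[1]}"):
                errors.append(f"scaffold {match[1]} is not directly before its task")
        if block["type"] == "from_shared" and PROMPT_KEY.fullmatch(block["key"]):
            if nxt.get("type") != "workspace":
                errors.append(f"{block['key']} has no workspace after it")
    return errors


section = [  # hypothetical fade: full scaffold, lighter scaffold, none
    {"type": "labeled", "label": "Before Task 1", "text": "Fold the strip into 4 equal parts."},
    {"type": "from_shared", "key": "t1", "label": "1"}, {"type": "workspace"},
    {"type": "labeled", "label": "Before Task 2", "text": "Count the parts first."},
    {"type": "from_shared", "key": "t2", "label": "2"}, {"type": "workspace"},
    {"type": "from_shared", "key": "t3", "label": "3"}, {"type": "workspace"},
]
errors = order_errors(section)
```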

---

## Word path only — how the renderer reads the file

Read this part on the Word path (`rendering/docx.md`); otherwise skip it.

- A `paragraph` or `labeled` block is at most 3 sentences. Parallel tier content goes in ONE `table`
  block — rows = phases or features, columns = tiers, ≤ ~25 words per cell. An aside longer than one
  sentence becomes its own `callout` block. The standard is quoted once: the target-standard
  callout, from `shared`.
- Section titles are heading blocks (`h2`/`h3`), not bold paragraphs; a scaffold prompt's short
  student-friendly subheading is an `h3` on its own line.
- Tabular content — data tables, "complete the table" tasks, row-and-column organizers — must be a
  `{"type": "table", "headers": [...], "rows": [[...]]}` block (a row of empty strings renders as
  ruled writing space). Never draw a table inside a `text` field: markdown pipe rows, box-drawing
  characters, ASCII art, and symbol glyphs (■, □) print literally on the page and fail print-safety.
  Never write bullet characters (•, -) inside a `text` string — use a `list` block; a paragraph
  collapses line breaks and the bullets run together into one line.
- Use `workspace` blocks for writing space — they render as open whitespace sized by grade
  automatically (lower grades get much more room, and K–5 prose answers get ruled lines; math work
  space stays open for drawing). Set `height_pt` only when a task needs more than the default:
  130–150 for full written explanations and exit tickets, 90–110 for short extension questions.
  Empty table cells are writing space and get a grade-banded minimum height automatically — don't
  set `empty_row_height_pt` below ~70pt for prose rows. This applies to every prose field in all
  four documents.
- Never write layout code and never edit a generated document directly — every change goes into
  `differentiation.json` and is re-rendered (instant). **Do not open, cat, head, or grep the
  renderer scripts** (everything in `scripts/`) — their behavior is fully specified by
  `rendering/docx.md`; reading script source tells you nothing these instructions don't already
  state.
- Styling: the top-level `theme` applies to all four documents; per-document `theme` overrides stay
  available.
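
Several of these rules are mechanical and can be spot-checked on the JSON itself, without touching
the renderer. A rough sketch: `word_path_warnings` is a hypothetical name, the sentence count is a
naive split on end punctuation (abbreviations inflate it), and ASCII art is not detected.

```python
import re

PIPE_ROW = re.compile(r"^\s*\|.*\|\s*$", re.MULTILINE)
GLYPH = re.compile(r"[\u2500-\u257F\u25A0\u25A1]")  # box-drawing range plus the two squares
BULLET = re.compile(r"\u2022|^\s*-\s", re.MULTILINE)


def word_path_warnings(block):
    """Hypothetical lint for one block against the Word-path rules."""
    warnings = []
    text = block.get("text", "")
    if block["type"] in ("paragraph", "labeled"):
        # Assumption: a sentence ends at ., ! or ? followed by whitespace.
        if len(re.split(r"(?<=[.!?])\s+", text.strip())) > 3:
            warnings.append("more than 3 sentences")
    if PIPE_ROW.search(text) or GLYPH.search(text):
        warnings.append("drawn table or glyph: use a table block")
    if BULLET.search(text):
        warnings.append("bullet character: use a list block")
    if block.get("empty_row_height_pt", 70) < 70:
        warnings.append("row height below 70pt (too short if the rows hold prose)")
    return warnings


bad = word_path_warnings({"type": "paragraph", "text": "| x | y |\n| 1 | 2 |"})
# In a table, a row of empty strings renders as ruled writing space.
good = word_path_warnings({"type": "table", "headers": ["x", "y"], "rows": [["", ""]]})
```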

### Fallback: bespoke generation code (Word path, exception only; on the canvas, extra artifacts are more artboards)

Only if the user explicitly asks for an artifact or layout the bundled renderer cannot express (a
different document type, landscape poster, slide deck, etc.): write generation code from scratch for
that artifact. Source its content from the same `differentiation.json` (especially `shared`) so it
stays consistent with the other artifacts. Tell the user this path is slower.

---

Copyright 2026 Anthropic, PBC · Copyright 2026 Learning Commons · SPDX-License-Identifier: Apache-2.0
