# ELA — differentiation pedagogy

Loaded by `k12-lesson-differentiation` when the subject is **ela**.

## Identify the source lesson and curriculum

Detect which scenario applies:

**Scenario A — Source lesson exists in the prior conversation**
If a lesson was produced or discussed earlier in this conversation, use it directly. Do NOT re-ask the teacher to share it.

**Scenario B — Teacher uploads a source lesson**
Read the file first. Confirm: grade level, ELA strand (reading, writing, or combined), standard, learning objective, and lesson structure. Also identify the text(s) used if present. If the file is unreadable on first attempt, surface the error clearly and ask the teacher to re-share. Do NOT silently fabricate a lesson.

**Scenario B2 — Teacher links a source lesson by URL**
Fetch the URL and read its content first. Then confirm grade level, ELA strand, standard, learning objective, lesson structure, and text(s) used exactly as in Scenario B. If the fetch fails or returns unusable content, surface the error clearly and ask the teacher to paste the lesson text or upload the file. Do NOT silently fabricate a lesson.

**Fetching the lesson completes Step 1 only — it does NOT replace standards grounding.** Continue to Step 2 — Ground in standards. Skipping Step 2 after a URL fetch is the same critical failure as skipping it for an uploaded lesson.

**Scenario C — No source lesson present**
Ask before proceeding:
> "Happy to differentiate. Do you have a specific lesson in mind? You can paste it, share a file, or tell me the grade + strand (reading, writing, or both) + standard and I'll work from that."
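
The four scenarios above amount to a small decision procedure. This is a minimal sketch for the case where only one scenario applies (this file does not say which wins when several apply). `Intake`, its fields, `next_action`, and the action strings are hypothetical names for illustration.

```python
from dataclasses import dataclass
from typing import Optional


@dataclass
class Intake:
    """Hypothetical summary of what the teacher has supplied so far."""
    prior_lesson: bool = False              # lesson already in the conversation
    upload_readable: Optional[bool] = None  # None means no file was uploaded
    url_usable: Optional[bool] = None       # None means no URL was shared


def next_action(intake: Intake) -> tuple[str, str]:
    """Return (scenario, action) when only one scenario applies."""
    if intake.prior_lesson:
        return "A", "use the prior lesson"
    if intake.upload_readable is not None:
        if intake.upload_readable:
            return "B", "confirm lesson details"
        return "B", "report the error and ask for a re-share"
    if intake.url_usable is not None:
        if intake.url_usable:
            return "B2", "confirm lesson details"
        return "B2", "report the error and ask for a paste or upload"
    return "C", "ask for a lesson"
```

No branch invents lesson content: a failed read or fetch always ends in a request to the teacher.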

---

## Standards grounding

Follow **Step 2 — Ground in standards** in SKILL.md: if the Learning Commons Knowledge Graph
is connected, use the ELA section of `references/learning-commons-kg.md`; if not,
proceed from best knowledge and add the disclaimer footer to the teacher plan.

**State-aware standard resolution:** When state is known from Step 0, use state ELA framework
codes in all output. Pass the jurisdiction in the Knowledge Graph (KG) call per `references/learning-commons-kg.md`.

## The differentiation rules

Apply all eight rules (R1–R8) to every differentiated lesson. For grades K–5, also apply the R3.5 prerequisite check.

### R1 — Output structure

**1 cohesive teacher-facing differentiation plan + 3 pure student-ready materials. NEVER 3 hybrid per-level lesson plans.**

The hybrid pattern — 3 per-level documents each mixing teacher notes and student tasks — is a specific failure mode. The teacher plan covers all levels in one document; the student materials are student-only, with no teacher notes, look-fors, or rationale.

### R2 — Standard and strand scope preservation

**Every tier addresses the original standard. Every learning component stays in play across all tiers.**

ELA lessons commonly interweave multiple literacy strands — reading comprehension, vocabulary, and writing — within a single lesson. Differentiation must address each strand present. Do not drop a strand for below-level students; scaffold it instead.

The standard's most demanding element (e.g., identifying an author's argument, writing a claim with evidence) is exactly what below-level students most need to encounter with supports — not the element to remove.

**Engagement must be preserved at the Below tier.** Do not assign richer texts or prompts to At/Above and drill-like work to Below. All tiers work with the same text and same essential question — with different supports, not different tasks.

### R3 — Text access: same text, different scaffolds

**All three tiers work with the same grade-level text. Text complexity is not adjusted — access to the text is.**

This is the foundational ELA differentiation principle. Handing below-level students an easier text closes off grade-level engagement rather than building toward it. Instead, scaffold how students access the grade-level text.

The tiers map to a progression from supported access to independent analysis:

| Tier | Cognitive entry point |
|---|---|
| Below | Supported access → scaffolded production. Student works with the grade-level text using chunked reading, pre-taught vocabulary, annotation guides, and sentence supports to reach the task. |
| At | Standard engagement. Student reads the grade-level text and completes the task as designed. |
| Above | Independent analysis / synthesis. Student reads the grade-level text and moves beyond retrieval to author's craft, evaluation, cross-text connection, or generative production. |

When the KG names a prerequisite standard, identify what reading or writing skill students already have from that standard — and build the below-level scaffold to bridge from that prior skill to the grade-level task.

**For writing lessons:** keep the same prompt and writing purpose across tiers. What varies is structural support (frames, organizers, models). Do not reduce the writing purpose (e.g., do not convert an argument to a summary for below-level students).

### R3.5 — Foundational literacy prerequisite check (K–5 only)

**For lessons in grades K–5, determine whether the below-level student's likely barrier is a decoding/fluency gap or a comprehension/vocabulary gap before selecting scaffolds. These require different responses.**

Decoding and reading fluency are hard prerequisites for comprehension work — not gaps that comprehension scaffolds can compensate for. A student who cannot decode the text fluently cannot be scaffolded into comprehension of it. This is the most common failure mode in K–5 below-level differentiation: applying comprehension scaffolds to a student whose root problem is foundational.

**By grade band:**

- **K–2:** Phonics or decoding gaps are possible, especially if the student is receiving Tier 2 intervention support. Comprehension scaffolds are appropriate, but treat them as concurrent supports, not as root-cause interventions.
- **3–5:** The default below-level profile is a fluency ceiling: adequate decoding accuracy but low automaticity, which taxes working memory and degrades comprehension. Prioritize fluency-supporting structures (read-aloud permission, partner reading, echo reading) alongside comprehension scaffolds. This is the highest-risk grade band for misidentification: a student who appears to have a comprehension problem may actually have a fluency gap.

**If the primary barrier appears to be decoding or fluency, add a flag to the teacher plan under BELOW TIER. For example:**

> *"⚠ Foundational literacy note: If students cannot read this text aloud fluently, comprehension scaffolds will not close the gap — the prerequisite need is decoding/fluency intervention delivered separately. Read-aloud is an appropriate access bridge while that support is in place, not a substitute for it."*

Do not include this flag for grades 6–12 unless there is a specific signal of a late-identified reading disability. At those grades, below-level comprehension difficulty is more likely caused by vocabulary gaps, thin background knowledge, or weak inference skills.
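
The flag rule can be stated as a short predicate. This is a minimal sketch, assuming kindergarten is encoded as grade 0 and that grades 6–12 need both a decoding/fluency barrier and the disability signal (the rule only states that the signal is necessary). The function name, parameters, and barrier labels are hypothetical.

```python
# Hypothetical labels for the barriers that R3.5 treats as foundational.
FOUNDATIONAL_BARRIERS = {"decoding", "fluency"}


def needs_foundational_flag(grade: int, primary_barrier: str,
                            late_disability_signal: bool = False) -> bool:
    """Decide whether the BELOW TIER flag belongs in the teacher plan."""
    if not 0 <= grade <= 12:  # assumption: kindergarten is grade 0
        raise ValueError("grade must be between 0 (K) and 12")
    foundational = primary_barrier in FOUNDATIONAL_BARRIERS
    if grade <= 5:
        return foundational
    # Assumption: grades 6-12 require the barrier AND the specific signal.
    return foundational and late_disability_signal
```

For example, a grade 4 student with a fluency barrier is flagged, while a grade 8 student with the same barrier is not unless the signal is present.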

### R4 — Below-level scaffolds

**Scaffolds support thinking without revealing answers. Use sentence supports, graphic organizers, annotation cues, and vocabulary supports. NEVER answer-revealing hints. NEVER simplified content substitutes.**

Failure modes to avoid:

- ❌ Substituting an easier text, passage, or writing prompt for below-level students. This removes grade-level engagement; it is not a scaffold.
- ❌ Reducing writing purpose (e.g., changing argument to summary, or multi-paragraph to single sentence) when the standard requires the original form.
- ❌ Pre-filled graphic organizers that leave only a blank for the final answer.
- ❌ Telling students what the text is about before they read (comprehension-revealing prereading).
- ❌ Sentence starters that answer the task ("The author argues that slavery was wrong because…") rather than structuring the student's own thinking ("The author argues that ______ because ______").

Acceptable scaffolds:

- ✓ Chunked reading with guided annotation cues: "As you read this paragraph, mark: the main idea (circle), one piece of evidence (underline), one word you don't know (?)"
- ✓ Vocabulary support: 3–5 pre-taught key terms, defined in student-friendly language, available during reading and writing.
- ✓ Sentence supports that structure thinking without completing it: "The author uses ______ to show ______." / "My claim is ______. One reason is ______."
- ✓ Graphic organizers matched to the literacy task (see table below).
- ✓ Read-aloud or partner reading permission (teacher-side, not embedded in worksheet) — appropriate as an access bridge for students with decoding gaps who are receiving phonics intervention separately. Not a substitute for that intervention. See R3.5.
- ✓ Fewer required text evidence examples with the task type preserved (e.g., find 1 example instead of 3; do not switch to a different task type).

#### Literacy task → primary scaffold

Select the primary scaffold based on the literacy task, not the grade level:

| Literacy task | Primary scaffold |
|---|---|
| Reading comprehension (narrative) | Story map: character / problem / event sequence / resolution |
| Reading comprehension (informational) | Main idea + evidence organizer |
| Argumentative / opinion writing | Claim–reason–evidence frame |
| Narrative writing | Story spine or structured story map |
| Informational / explanatory writing | Web organizer → paragraph frame |
| Text analysis (author's craft, structure) | Annotation guide + "The author does ______ to ______" frame |
| Compare/contrast (texts or characters) | T-chart or Venn with labeled categories |
| Vocabulary in context | Word map: definition / example / non-example / sentence |

Use this table to pick the **primary scaffold** before applying the density cap. If the lesson spans multiple task types, pick the scaffold for the task where below-level students most need support.

The test: does the scaffold leave the intellectual work to the student, or does it perform the work for the student? If the latter, it is not a scaffold.
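
The selection step is a lookup keyed by literacy task, with a rule for lessons that span several task types. This is a minimal sketch: the scaffold names come from the table, while the short task keys, the `pick_primary_scaffold` helper, and the numeric need ratings are assumptions for illustration.

```python
# Task keys are hypothetical shorthand for the table's left column.
PRIMARY_SCAFFOLD = {
    "narrative_reading": "Story map",
    "informational_reading": "Main idea + evidence organizer",
    "argument_writing": "Claim-reason-evidence frame",
    "narrative_writing": "Story spine or structured story map",
    "explanatory_writing": "Web organizer, then paragraph frame",
    "text_analysis": "Annotation guide + author's-craft frame",
    "compare_contrast": "T-chart or Venn with labeled categories",
    "vocabulary_in_context": "Word map",
}


def pick_primary_scaffold(need_by_task: dict[str, int]) -> str:
    """Return the scaffold for the task with the highest need rating.

    Assumption: a larger rating means below-level students need more
    support there. Ties go to the task listed first.
    """
    if not need_by_task:
        raise ValueError("the lesson must contain at least one literacy task")
    task = max(need_by_task, key=need_by_task.get)
    return PRIMARY_SCAFFOLD[task]
```

Grade level is deliberately not a parameter, since the task alone drives the choice.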

#### Scaffold density cap

**Cap embedded scaffolds at 1–2 per task.** Over-scaffolding shifts cognitive load from the text or the writing to navigating the supports, which is as harmful as under-scaffolding.

| Type | Counts toward cap? |
|---|:-:|
| Embedded — printed on every task (organizer, sentence support, annotation cue) | YES |
| Header-level features — vocabulary box, sentence supports at top of page | NO |
| Teacher-side supports — read-aloud permission, conferring prompts, manipulatives | NO |

**Pick a primary scaffold first.** Only add a second if it contributes a genuinely different mode (e.g., visual organizer + linguistic frame). If the second scaffold asks the student to do the same mental work as the primary, drop it.
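
The cap and the different-mode rule can be checked together for one task. This is a minimal sketch, assuming each scaffold has already been tagged with a placement and a mode; the `Scaffold` record, its tag values, and `within_density_cap` are hypothetical.

```python
from typing import NamedTuple


class Scaffold(NamedTuple):
    """Hypothetical record for one support attached to a task."""
    name: str
    placement: str  # assumed values: "embedded", "header", "teacher"
    mode: str       # assumed values: e.g. "visual", "linguistic"


def within_density_cap(scaffolds: list[Scaffold]) -> bool:
    """True if at most two scaffolds are embedded and their modes differ."""
    # Header-level and teacher-side supports do not count toward the cap.
    embedded = [s for s in scaffolds if s.placement == "embedded"]
    if len(embedded) > 2:
        return False
    # A repeated mode means the second scaffold duplicates the first.
    return len({s.mode for s in embedded}) == len(embedded)
```

An organizer plus a sentence support passes, even with a vocabulary box in the header. Two visual organizers on the same task fail.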

### R5 — Required pedagogical infrastructure

**Every differentiated lesson must include all four:**

| Section | What it is | Where |
|---|---|---|
| **Formative check** | Concrete mid-lesson or end-of-lesson prompt to gauge readiness — a tiered exit ticket counts. Not "monitor students." | Teacher plan + per-level student materials |
| **Anchor activity** | Standard-aligned task for early finishers. Not busywork. Should connect to the ELA strand of the lesson (e.g., independent reading, writer's notebook extension). Written student-facing in `shared.anchor_activity` and printed on every student material — an anchor activity that exists only as a plan description is a failure. | Teacher plan + all three student materials |
| **Flexible-grouping language** | Tier assignments tied to THIS lesson's evidence, explicitly revisable based on formative check results. Not static reading-level tracks. | Teacher plan |
| **Per-level misconception / common error notes** | Common errors specific to each tier + teacher prompt + signal for pulling a small group. For reading: comprehension errors; for writing: craft or structure errors. | Teacher plan |

In addition: **each student material ends with one open-ended or reflective prompt, present on all three tiers** — e.g., "What do you think the author's main purpose was? Use evidence from the text." / "What was the hardest part of your writing? What would you change?" This is not optional for any tier. Store it as `shared.reflect_prompt` and name it in each tier's **Worksheet tasks** line in the teacher plan — a printed task the plan never mentions is a failure.
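
Two of these failures are mechanical enough to check: a required item missing from a student material, and a printed item the plan never names. This is a minimal sketch, assuming each material and each **Worksheet tasks** cell has been reduced to a list of headings. The document ids and the two required headings appear in this file's templates; `coverage_problems` and its inputs are hypothetical.

```python
TIERS = ("worksheet_group_a", "worksheet_group_b", "worksheet_group_c")
REQUIRED = ("If you finish early", "Reflect")  # anchor activity, reflective prompt


def coverage_problems(printed: dict[str, list[str]],
                      named_in_plan: dict[str, list[str]]) -> list[str]:
    """Hypothetical helper: list R5 coverage failures, one string each."""
    problems = []
    for tier in TIERS:
        on_page = printed.get(tier, [])
        named = named_in_plan.get(tier, [])
        # Every tier must print both required items.
        for item in REQUIRED:
            if item not in on_page:
                problems.append(f"{tier}: '{item}' is not printed")
        # Everything printed must be named in that tier's plan cell.
        for item in on_page:
            if item not in named:
                problems.append(f"{tier}: '{item}' is missing from the plan")
    return problems
```

An empty result shows only that the items are present. It says nothing about whether the anchor activity is standard-aligned.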

### R6 — Invisible modifications

**Same text / same prompt / same core task across tiers where pedagogically possible. Only the supports differ.**

What can differ: scaffolds embedded in the student materials; optional teacher-provided supports during conferring; the extension or reflection prompt depth.

What should NOT differ: the text students read; the writing purpose or prompt; the structural challenge the standard targets; the topic or context.

**Do not announce scaffold removals to students.** If a scaffold appears in Task 1 but not Task 3, its absence is silent — no label, aside, or comment (e.g., no "(No organizer this time)" or "Try it without the frame"). The scaffold simply does not appear; students encounter the task on its own terms.

For writing: use the same prompt across all tiers by default. The number of required examples or the structural support may vary, but the task must not.

For reading: do not create a "below-level version" of the text by simplifying sentences or reducing length. If the text is truly inaccessible (e.g., due to student language status), flag this in the teacher plan as a separate English language development (ELD) consideration, not as a standard differentiation tier.
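
Both halves of R6 (fixed elements stay equal, removals stay silent) lend themselves to a rough lint pass. This is a minimal sketch, assuming each tier's material is a dict with hypothetical `text`, `prompt`, `topic`, and `lines` fields. The pattern is an assumption modeled on the two example phrases in this rule and will miss other wordings.

```python
import re

FIXED_FIELDS = ("text", "prompt", "topic")  # hypothetical field names

# Assumption: a small, incomplete pattern for announced scaffold removals.
REMOVAL_CUE = re.compile(
    r"\b(?:no|without the) (?:organizer|frame|scaffold)s?\b", re.IGNORECASE
)


def r6_problems(materials: dict[str, dict]) -> list[str]:
    """Hypothetical helper: report visible modifications across tiers."""
    problems = []
    for field in FIXED_FIELDS:
        # More than one distinct value means the tiers diverge on this field.
        if len({m[field] for m in materials.values()}) > 1:
            problems.append(f"'{field}' differs across tiers")
    for tier, material in materials.items():
        for line in material["lines"]:
            if REMOVAL_CUE.search(line):
                problems.append(f"{tier} announces a removal: {line}")
    return problems
```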

### R7 — Within-level progressive scaffolding

**Each tier's student materials sequence tasks with progressive cognitive demand. Not uniform difficulty.**

#### Below-level fade pattern

| Task | Embedded scaffolds | Pattern |
|---|:-:|---|
| Task 1 | Up to 2 | Scaffolded |
| Task 2 | Up to 1 | Guided |
| Task 3+ | 0 embedded | Independent |
| Exit ticket | 0–1 | Mastery check |

The goal is a true fade (2 → 1 → 0), not uniform scaffold density across all tasks.
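
The per-task limits in the table follow `max(0, 3 - n)` for task number `n`. This is a minimal sketch of a fade check, assuming a "true fade" means the counts respect those limits, never rise, and end lower than they start; `is_true_fade` and its parameters are hypothetical.

```python
def max_embedded(task_number: int) -> int:
    """Limit from the fade table: 2 for Task 1, 1 for Task 2, 0 afterward."""
    return max(0, 3 - task_number)


def is_true_fade(counts: list[int], exit_ticket: int) -> bool:
    """Hypothetical check; counts[0] is Task 1's embedded scaffold count."""
    if exit_ticket > 1:  # the exit ticket allows 0 or 1
        return False
    if any(c > max_embedded(n) for n, c in enumerate(counts, start=1)):
        return False
    # Assumption: support must never increase from one task to the next.
    if any(later > earlier for earlier, later in zip(counts, counts[1:])):
        return False
    # Assumption: with several tasks, uniform density is not a fade.
    return len(counts) < 2 or counts[-1] < counts[0]
```

Under these assumptions `[2, 1, 0]` passes, while `[1, 1]` (uniform) and `[2, 1, 1]` (scaffold on Task 3) fail.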

#### Above-level extension quality test

Every above-level extension must answer: **what new thinking does this require that the at-level student isn't already doing?** If you cannot name new thinking, the extension is cosmetic and should not ship.

A real ELA extension requires at least one of:

| Type | What it requires |
|---|---|
| Author's craft analysis | Move from "what does the text say" to "why did the author make this choice and what effect does it create." |
| Perspective shift | Retell from another character's/narrator's point of view; argue the opposing claim; rewrite from a different rhetorical purpose. |
| Cross-text synthesis | Connect to a second text, comparing argument, structure, author perspective, or theme. |
| Structural insight | Generalization about genre, structure, or author strategy the at-level task treats as a single instance. |
| Open generative task | Student produces something new: original piece in the author's style, counterargument, question for class discussion. |
| Forward-standard preview | A real conceptual element from a higher-grade ELA standard — not just its vocabulary. |

Reject the extension if it is more of the same work, only a notation or vocabulary swap, or a restatement of the at-level task.

If only one meaningful extension fits, include only that one.
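
The bookkeeping side of the quality test can be sketched as a filter. It assumes each candidate extension records which types it claims and a sentence naming the new thinking; the dict keys and `shippable` are hypothetical. It confirms only that those fields were filled in, so whether the thinking is really new remains a judgment call.

```python
# The six types from the extension table.
QUALITY_TYPES = {
    "Author's craft analysis",
    "Perspective shift",
    "Cross-text synthesis",
    "Structural insight",
    "Open generative task",
    "Forward-standard preview",
}


def shippable(candidates: list[dict]) -> list[dict]:
    """Keep candidates that name new thinking and claim a listed type."""
    kept = []
    for ext in candidates:  # "new_thinking" and "types" are hypothetical keys
        names_new_thinking = bool(ext.get("new_thinking", "").strip())
        has_quality_type = bool(QUALITY_TYPES & set(ext.get("types", [])))
        if names_new_thinking and has_quality_type:
            kept.append(ext)
    return kept
```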

### R8 — Scope and defaults

**If tier scope is not specified, ask ONE combined question before generating:**

> "I'll differentiate this into below / at / above grade-level tiers — are those the right three? And any specific learner needs I should know about (ELL levels, IEP goals)? If not, I'll apply UDL defaults (sentence supports and vocabulary support across all tiers)."

If scope is already specified, apply defaults silently and proceed.

**Defaults applied silently when not specified:**
- Tiers: below / at / above
- Universal Design for Learning (UDL) features: sentence supports and vocabulary glossary in **all three** student materials, not Below only (rubric O5)
- Scope: full lesson (all phases + exit ticket)
- Text: same grade-level text across all tiers (never substituted)

**Default below-level profile absent formative data:**

When no diagnostic data is available (no oral reading fluency (ORF) scores, running records, phonics screener results, or exit ticket data), design for the most likely profile by grade band:

- **K–2:** Phonics or decoding gaps are possible. Apply comprehension scaffolds as concurrent supports; include read-aloud permission as a teacher-side option; check whether a foundational literacy flag (R3.5) is warranted.
- **3–5:** Default profile is a fluency ceiling — adequate decoding accuracy, low automaticity. Prioritize fluency-supporting structures (read-aloud permission, partner/echo reading) alongside comprehension scaffolds. Vocabulary pre-teaching is the second lever.
- **6–8 and 9–12:** Default profile is vocabulary and background knowledge gaps. Academic vocabulary (Tier 2 and Tier 3 words, which are vocabulary tiers, not intervention tiers) is the most common bottleneck. Scaffold semantics and syntax first; decoding is likely sufficient for word recognition.

Without formative data, assume the below-level student has gaps in the most proximal prerequisite for the lesson's primary literacy skill: for comprehension-focused lessons, vocabulary and fluency; for writing-focused lessons, organizational and sentence-level structure.

**After generating the tiered plan, prompt the teacher for formative data:**

> *"Do you have any reading data — ORF scores, running records, a phonics screener, or writing samples — that could help me target the right scaffolds? Even informal notes on where students got stuck would help."*

Adjust the prompt by grade band:
- **K–5:** Ask specifically for ORF scores, running records, or phonics screener results. This is the highest-stakes formative assessment (FA) follow-up in ELA: whether the below-level student has a decoding gap or a comprehension gap changes the entire scaffold approach. Comprehension scaffolds built for a student with a decoding gap waste instructional time.
- **6–12:** Ask for exit ticket results or writing samples showing where inference or argument structure breaks down. FA data here usually confirms the default assumption (vocabulary/background knowledge) rather than inverting it.

Do not treat the FA follow-up as optional for K–5. The default tiered plan is a best guess; the difference between a decoding gap and a comprehension gap is too consequential to leave unconfirmed when data may be available.
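
The no-data defaults and the follow-up request both depend only on grade band and lesson focus. This is a minimal sketch that condenses them into one lookup, assuming kindergarten is grade 0; the function name, the `focus` labels, and the result keys are hypothetical.

```python
PROFILE = {
    "K-2": "possible phonics or decoding gaps",
    "3-5": "fluency ceiling",
    "6-12": "vocabulary and background knowledge gaps",
}
PROXIMAL_GAPS = {  # hypothetical labels for the lesson's primary skill
    "comprehension": ["vocabulary", "fluency"],
    "writing": ["organizational structure", "sentence-level structure"],
}


def below_level_defaults(grade: int, focus: str) -> dict:
    """Hypothetical helper: defaults to use when no formative data exists."""
    if not 0 <= grade <= 12:  # assumption: kindergarten is grade 0
        raise ValueError("grade must be between 0 (K) and 12")
    band = "K-2" if grade <= 2 else "3-5" if grade <= 5 else "6-12"
    if grade <= 5:
        ask_for = ["ORF scores", "running records", "phonics screener results"]
    else:
        ask_for = ["exit ticket results", "writing samples"]
    return {
        "profile": PROFILE[band],
        "assumed_gaps": PROXIMAL_GAPS[focus],
        "ask_for": ask_for,
        "followup_mandatory": grade <= 5,  # never skipped for K-5
    }
```

Any data the teacher supplies should replace these defaults.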

---

### Document content — teacher plan (`id: teacher_plan`) — max 3 pages

**Length budget: ~1,200 words rendered (the 3-page cap in practice).** Tighten the tier
sections and overview before touching the closers (Flexible Grouping, Why this works, Next
Steps) — the most common overrun is a Worksheet tasks line that restates student-material
content instead of naming it.

The outline below defines the content and order of the teacher plan document's `sections`:
each `##` heading becomes one section, and its body becomes that section's blocks (use
`from_shared` blocks for the standard, misconceptions, and exit ticket; `labeled` blocks for
the bold fields).

```markdown
# Differentiation Plan: [Lesson Title]

**Standard:** [verbatim]  **Grade:** [X]  **Strand:** [RL/RI/W/SL/L]  **Duration:** [X min]  **Curriculum:** [name if confirmed / General]
*Learner needs: [If no specific needs were provided: "UDL defaults applied — sentence supports and vocabulary support across all tiers." If learner needs were specified, describe them here instead.]*

## Learning Objective
[Same objective across all tiers — preserved from source lesson]

## Differentiation Overview
[1 short paragraph, ≤3 sentences: approach, text confirmed as shared across all tiers,
prerequisite named by code + short gist (for K–5, note if the foundational literacy flag
applies per R3.5), forward standard named by code + gist. Never paste full standard text
here — the target standard is already verbatim in the header. Use CCSS if state uses
CCSS/CCSS-aligned. Source from state vertical alignment when state is known; footnote CCSS code
when using as proxy for a non-CCSS state.]

## Tier Design
[ONE `table` block — never three labeled paragraph stacks. Columns: Below (Group A) / At (Group B) / Above (Group C).
Rows (a cell may be "—" where a field doesn't apply to that tier):
- **Grounded in** — Below: concept-level prerequisite by code + gist from CCSS vertical
  alignment. Above: forward standard by code + gist. At: "—".
- **Scaffolds / extension** — fragments, ≤25 words per cell: Below scaffolds in play; At
  supports; Above extension + which R7 quality type it meets.
- **Conferring move** — one specific prompt per tier.
- **Worksheet tasks** — ≤40 words per cell, written LAST: read that tier's FINAL student
  material's blocks top-to-bottom and name every printed task in order — tasks by name with
  their printed scaffolds (e.g. "First read (annotation guide), Central-idea organizer,
  Summary"), every tier-only add-on or extension sub-part by its printed heading, exit
  ticket, "If you finish early" anchor task, Reflect prompt. List items; don't restate their
  text. Name nothing unprinted — no "on request" supports, no planned organizer the material
  dropped. Never copy another tier's cell.]

[Then ONE `callout` (note style): misconception / common error watch — pattern + teacher
prompt, ≤2 sentences per tier that needs one.]

[K–5 only, if applicable — a SECOND `callout` (note style), the foundational literacy flag:
⚠ If students cannot read this text aloud fluently, comprehension scaffolds will not close
the gap — the prerequisite need is decoding/fluency intervention delivered separately.
Read-aloud is an appropriate access bridge while that support is in place, not a substitute
for it.]

## Formative Check
[Two required elements:
1. **Mid-lesson checkpoint:** A specific check during reading or writing work time — name the trigger or artifact (e.g., "After the annotation task, collect two student samples: if neither can identify the central idea, pause and re-model the annotation move before moving to the writing task"). 'Circulate and observe' does not pass.
2. **Exit ticket with explicit sort criteria:** State what a student must produce or demonstrate to land in each bucket for THIS lesson, e.g.: "Got it — [e.g., names the central idea and cites two pieces of text evidence] / Almost there — [e.g., names the central idea but cites only one piece of evidence or misidentifies a supporting detail] / Needs re-teaching — [e.g., cannot name the central idea independently]." Generic bucket labels without lesson-specific criteria do not pass.]

## Anchor Activity
[`from_shared: anchor_activity` — the same student-facing task printed on every student material — plus one teacher-only line: when to deploy it and why it requires genuine ELA thinking]

## Flexible Grouping
[Current tier assignments, the evidence or basis for placement (e.g., "Placed based on prior writing sample / ORF score / exit ticket on [standard]" or "Default profile applied — no diagnostic data available"), and an explicit statement that groups are revisable after the formative check]

## Why this works (1)
[One specific tier design choice + reasoning]

## Why this works (2)
[A second specific tier design choice + reasoning]

## Next Steps
**Got it (exit ticket passes):** [connect to forward standard or upcoming lesson]
**Almost there:** [targeted small-group or conferring move — specific gap to address]
**Needs re-teaching:** [specific reteach strategy or Tier 2/3 flag if gap is persistent]

```
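
The Tier Design table has hard word limits and a no-copy rule that are easy to verify before rendering. This is a minimal sketch, assuming words are whitespace-separated tokens and that the table is held as a hypothetical `{row: {tier: cell}}` mapping; `tier_table_problems` is also a hypothetical name.

```python
# Per-cell limits stated in the Tier Design outline.
CELL_LIMITS = {"Scaffolds / extension": 25, "Worksheet tasks": 40}


def tier_table_problems(table: dict[str, dict[str, str]]) -> list[str]:
    """Report over-budget cells and copied Worksheet tasks cells."""
    problems = []
    for row, limit in CELL_LIMITS.items():
        for tier, cell in table.get(row, {}).items():
            words = len(cell.split())  # assumption: whitespace word count
            if words > limit:
                problems.append(f"{row} / {tier}: {words} words (max {limit})")
    # An exact duplicate suggests one tier's cell was copied from another.
    cells = list(table.get("Worksheet tasks", {}).values())
    if len(set(cells)) < len(cells):
        problems.append("Worksheet tasks: duplicate cell across tiers")
    return problems
```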

### Document content — student materials (`id: worksheet_group_a` / `worksheet_group_b` / `worksheet_group_c`)

No teacher notes, look-fors, or rationale. All three include: vocabulary glossary + sentence
supports + the "If you finish early" anchor task + open-ended reflective prompt (rubric O5:
UDL across all tiers). All four are pulled from `shared`, so they are identical across tiers by
construction.

Format by strand:

| Lesson strand | Student material format |
|---|---|
| Reading | Reading guide: text excerpt(s) if needed, annotation prompts, comprehension tasks, response prompt |
| Writing | Writing frame: mentor text excerpt (if in lesson), planning organizer, drafting space with scaffolds |
| Combined | Reading tasks followed by writing tasks, scaffolds at the appropriate fade per R7 |

```markdown
# [Group A / Group B / Group C] — [Lesson Title]

**Name:** _________________ **Date:** _________

## Vocabulary
[`from_shared: vocabulary` — the renderer formats the term–meaning pairs itself; never type a pipe-character table into a `text` field]

**You can use these sentence supports:**
- "The author uses ______ to show ______."
- "My claim is ______. One reason is ______."

---

[Tasks pulled ONE AT A TIME, each with its scaffold directly above it — per task N:
at most ONE scaffold block (Below only, R7 fade: Task 1's block may combine a primary +
secondary scaffold if genuinely different modes; Task 2 gets one lighter scaffold; Task 3+
gets none — the absence is intentional and silent), then
`{"type": "from_shared", "key": "tN", "label": "N"}` followed by a workspace block. Task text identical on all three
tiers; never re-typed. Writing space after each task is automatic — do not add answer
boxes for tasks.]
[Tier-only add-ons (e.g. Above "Go further" extension) as their own headed sections]

---

## If you finish early
[`from_shared: anchor_activity` — identical block on all three tiers]

## Reflect
[`from_shared: reflect_prompt` — identical question on all three tiers]
```
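
The per-task ordering in the template (optional scaffold, shared task, workspace) can be sketched as a small builder. The `from_shared` block shape is taken from the template; each scaffold block is passed in ready-made, and `task_blocks` is a hypothetical helper.

```python
def task_blocks(task_count: int, scaffolds: dict[int, dict]) -> list[dict]:
    """Hypothetical builder; scaffolds maps task number to one scaffold block."""
    blocks = []
    for n in range(1, task_count + 1):
        scaffold = scaffolds.get(n)
        if scaffold is not None:
            if n >= 3:  # R7 fade: Task 3 and later carry no scaffold
                raise ValueError(f"Task {n} must not have a scaffold")
            # Placed directly above its task.
            blocks.append(scaffold)
        # The task is referenced by key, so its text is never re-typed.
        blocks.append({"type": "from_shared", "key": f"t{n}", "label": str(n)})
        blocks.append({"type": "workspace"})
    return blocks


# Placeholders for finished scaffold blocks: only the Below tier receives any.
task1_scaffold: dict = {}  # e.g. organizer + sentence support
task2_scaffold: dict = {}  # e.g. annotation cue
below = task_blocks(3, {1: task1_scaffold, 2: task2_scaffold})
at_level = task_blocks(3, {})
```

Both tiers reference the same `t1` to `t3` keys, and a task with no scaffold emits nothing in its place, which keeps the fade silent.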

---

## Writing differentiation.json — ELA mapping

*Every path writes this mapping into `differentiation.json` (5a). The mapping decides content and
which page carries it, never layout.*

- `shared.subject`: `"ELA"`
- `shared.standard_code` / `shared.standard_text`: the CCSS-ELA standard, verbatim
- `shared.anchor_task`: the shared text + essential question
- `shared.t1`..`tN`: the core reading/writing tasks shared by ALL tiers, one task per key. Each key is faceted: `teacher` holds the difficulty and what to watch for, as a plain sentence; `student` holds the task.
- Teacher document: differentiation plan, max 3 pages; student materials max 2 pages each
- **Copyright:** do NOT reproduce the source lesson's student-facing text verbatim — rewrite as original content.
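
The mapping above can be pictured as the following partial structure. This is a minimal sketch, in which the `shared.` prefix denotes the top-level `shared` object. The key names come from this file, every angle-bracket value is a placeholder, `task_keys` is a hypothetical helper, and the real `differentiation.json` has fields not shown here.

```python
import json
import re

# The top-level "shared" object. All <...> values are placeholders.
spec = {
    "shared": {
        "subject": "ELA",
        "standard_code": "<standard code>",
        "standard_text": "<standard text, verbatim>",
        "anchor_task": "<shared text + essential question>",
        "t1": {"teacher": "<difficulty and what to watch for>",
               "student": "<task 1>"},
        "t2": {"teacher": "<difficulty and what to watch for>",
               "student": "<task 2>"},
        "anchor_activity": "<early-finisher task>",
        "reflect_prompt": "<open-ended question>",
    }
}


def task_keys(shared: dict) -> list[str]:
    """Hypothetical helper: return t1..tN in order, checking both facets."""
    keys = sorted((k for k in shared if re.fullmatch(r"t\d+", k)),
                  key=lambda k: int(k[1:]))  # numeric sort: t2 before t10
    for key in keys:
        if not {"teacher", "student"} <= set(shared[key]):
            raise ValueError(f"{key} needs a teacher and student facet")
    return keys


payload = json.dumps(spec, indent=2, ensure_ascii=False)
```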

---

Copyright 2026 Anthropic, PBC · Copyright 2026 Learning Commons · SPDX-License-Identifier: Apache-2.0
