# Learning Commons Knowledge Graph — call sequences (differentiation)

Used by `k12-lesson-differentiation` Step 2 **only when the LC Knowledge Graph connector is
available**. If it is not connected, skip this file entirely (SKILL.md Step 2 has the fallback).
Each section below is the call sequence for one subject. Calling the KG when connected is
mandatory; not calling it is a critical failure.

## Resolving the standard (all subjects)

Resolve the standard with `find_standard_statement`, passing `academicSubject` and `jurisdiction` (the U.S. state) when they're known:

- **A code is provided** (named in the source lesson or by the teacher): search by code — `find_standard_statement(code=<code>, academicSubject="<subject>")`. A code search matches both the code itself and everything beneath it (prefix match): a leaf like `3.NF.A.1` returns just that standard, while a parent like `2.OA` returns `2.OA` plus all `2.OA.*`. **If it returns nothing**, the code's format probably doesn't match the graph's — fall back to keyword search (below); its results come back with real `code` values that reveal the correct format, which you can use to retry the code search.
- **No code provided**: start with keyword search — `find_standard_statement(keywords=["<word or phrase>", "<word or phrase>", …], academicSubject="<subject>")`. `keywords` is a **list** of topic words/phrases; a standard matches if ANY of them appears in its description. Pick the best-matching standard from the returned `standards` array — its `code` can seed a follow-up code search for related standards (e.g. its parent prefix to pull the whole family).

When a returned standard has children, they come back in its `subStandards` array — use whichever is most relevant to the user's request, the standard itself or one of its sub-standards.

From the chosen standard, extract the verbatim statement text, its `code`, and its `caseIdentifierUUID`. Store the UUID: every subsequent call that looks up data by standard requires it.
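
The code-then-keyword fallback can be sketched as below. This is a minimal sketch, not the connector's implementation: `resolve_candidates`, `fake_find`, and `FAKE_GRAPH` are hypothetical, the records are placeholders, and `fake_find` hands back the matching records as a plain list.

```python
from typing import Callable, Optional


def resolve_candidates(
    find: Callable[..., list],
    subject: str,
    keywords: list,
    code: Optional[str] = None,
    jurisdiction: Optional[str] = None,
) -> list:
    """Hypothetical helper: try the code first, then fall back to keywords."""
    common = {"academicSubject": subject}
    if jurisdiction:  # pass the state only when it is known
        common["jurisdiction"] = jurisdiction
    if code:
        hits = find(code=code, **common)
        if hits:
            return hits
    # No code, or the code's format did not match the graph's.
    return find(keywords=keywords, **common)


# Placeholder records, not real KG data.
FAKE_GRAPH = [
    {"code": "2.OA", "description": "placeholder: operations family"},
    {"code": "2.OA.A.1", "description": "placeholder: word problems"},
    {"code": "3.NF.A.1", "description": "placeholder: unit fractions"},
]


def fake_find(academicSubject, code=None, keywords=None, jurisdiction=None):
    """Hypothetical stand-in for the lookup; returns the matching records."""
    if code is not None:  # the code itself plus everything beneath it
        hits = [s for s in FAKE_GRAPH
                if s["code"] == code or s["code"].startswith(code + ".")]
    else:  # ANY keyword may match
        hits = [s for s in FAKE_GRAPH
                if any(k in s["description"] for k in keywords)]
    return hits


family = resolve_candidates(fake_find, "Mathematics", ["operations"], code="2.OA")
fallback = resolve_candidates(fake_find, "Mathematics", ["unit fraction"], code="3NFA1")
print([s["code"] for s in family])    # ['2.OA', '2.OA.A.1']
print([s["code"] for s in fallback])  # ['3.NF.A.1']
```

In the second call the malformed code finds nothing, and the keyword result reveals the format (`3.NF.A.1`) to use when retrying the code search. Choosing the best candidate stays a judgment call, so the sketch returns the whole list.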

## Mathematics


**Complete steps 1–3 (standard, progression, misconceptions) before drafting. Not calling when connected is a critical failure.**

Note any standard code the source lesson names — the resolution step searches by it when present.

Once the standard resolves, the two progression calls (backward and forward), the misconceptions call, and the learning-components call depend only on its `caseIdentifierUUID`. Issue those four as one parallel batch, each with its full parameters as specified below. Step 5 below (IM lesson materials) is not part of the batch: it has its own lookup modes and teacher confirmation.
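
A minimal sketch of that four-call batch, assuming an async dispatcher. `fetch_math_batch`, `call_tool`, and `echo_tool` are hypothetical names, and passing `caseIdentifierUUID` as a named argument is an assumption; the tool names and the `direction` and `subject` values come from this section.

```python
import asyncio


async def fetch_math_batch(call_tool, uuid: str) -> dict:
    """Hypothetical helper: issue the four UUID-only calls concurrently."""
    requests = {
        "prerequisite": ("find_standards_progression_from_standard",
                         {"direction": "backward"}),
        "forward": ("find_standards_progression_from_standard",
                    {"direction": "forward"}),
        "misconceptions": ("find_misconceptions_for_standard",
                           {"subject": "Mathematics"}),
        "components": ("find_learning_components_from_standard", {}),
    }
    # gather() returns results in argument order, so zip() pairs them correctly.
    # Assumption: the UUID is passed as a named argument.
    results = await asyncio.gather(*(
        call_tool(name, caseIdentifierUUID=uuid, **extra)
        for name, extra in requests.values()
    ))
    return dict(zip(requests, results))


async def echo_tool(name: str, **params) -> dict:
    """Hypothetical stand-in that echoes the request instead of calling the KG."""
    await asyncio.sleep(0)
    return {"tool": name, **params}


batch = asyncio.run(fetch_math_batch(echo_tool, "example-uuid"))
print(batch["prerequisite"]["direction"])  # backward
```

Because none of the four calls consumes another's output, the batch waits only for the slowest call rather than for all four in sequence.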

**Available tools:** `find_standard_statement`, `find_standards_progression_from_standard`, `find_misconceptions_for_standard`, `find_learning_components_from_standard`, `find_curriculum_lessons`, `find_materials_for_lesson`.

1. **Standard**: Resolve the standard per *Resolving the standard* above with
   `academicSubject="Mathematics"` and, when state is known from Step 0 state detection,
   `jurisdiction="<state>"` → verbatim statement text and `caseIdentifierUUID`.

   When `jurisdiction` is passed and the KG returns a state-specific standard, use that
   standard's code and text verbatim. Use the CCSS fallback chain in math.md R3 only if the teacher's state is neither known nor inferable.

2. **Prerequisite and forward standard**: Make both calls. Omitting either is a critical failure.
   - `find_standards_progression_from_standard(caseIdentifierUUID, direction="backward")` → extract the single primary prerequisite standard, verbatim. This grounds the Below tier.
   - `find_standards_progression_from_standard(caseIdentifierUUID, direction="forward")` → extract the single primary forward standard, verbatim. This grounds the Above tier.

3. **Misconceptions**: Call `find_misconceptions_for_standard(caseIdentifierUUID, subject="Mathematics")` → extract the 3 most relevant misconceptions. For each, keep only the student behavior and the teacher move, rewritten in your own words. If no results, draft 3 from training knowledge.

4. **Learning components** (optional, for the teacher plan): Call `find_learning_components_from_standard(caseIdentifierUUID)` → extract up to 5 sub-skill descriptions. Use them to verify R2: all components must appear across all three tiers.

5. **IM lesson materials** (only when BOTH conditions hold: Illustrative Mathematics (IM) is confirmed as the curriculum AND the teacher named the lesson rather than uploading or linking it, i.e. Scenario B3): Call `find_curriculum_lessons` with `author="Illustrative Mathematics"`. Use the mode that matches what the teacher provided:
   - **Teacher named by position** (e.g., "Grade 6, Unit 2, Lesson 3"): use `ordinalName="Grade N, Unit N, Lesson N"`. Expand abbreviations first.
   - **Teacher named by title**: use `lessonName="<content words from the title>"`. No grade/unit/lesson numbers.

   If multiple candidates are returned, echo their `fullOrdinalName` and `lessonName` back to the teacher to confirm which lesson is meant. Once confirmed, call `find_materials_for_lesson(lessonIdentifier, materialSource=["lesson", "activity"])` → extract: (a) activity names and sequence, (b) problem types and unknown positions addressed, (c) discourse moves. Use these to ground tier task design in the actual lesson structure; do not reproduce student-facing text verbatim.

   If the teacher uploaded or linked the lesson (Scenarios B or B2), skip this step — lesson content is already available.
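
The gate and mode choice in step 5 can be sketched as follows. `im_lesson_query` is a hypothetical helper, and the pattern is an assumption that covers numeric grades written as `Grade 6, Unit 2, Lesson 3` or `G6 U2 L3`; other spellings would need their own handling.

```python
import re
from typing import Optional

# Assumption: numeric grade, with long or single-letter labels.
POSITION = re.compile(
    r"\bG(?:rade)?\s*(\d+)[\s,]*U(?:nit)?\s*(\d+)[\s,]*L(?:esson)?\s*(\d+)",
    re.IGNORECASE,
)


def im_lesson_query(im_confirmed: bool, scenario: str, named_as: str) -> Optional[dict]:
    """Hypothetical helper: arguments for `find_curriculum_lessons`, or None to skip."""
    if not (im_confirmed and scenario == "B3"):
        return None  # both conditions must hold
    query = {"author": "Illustrative Mathematics"}
    match = POSITION.search(named_as)
    if match:  # named by position: expand abbreviations
        grade, unit, lesson = match.groups()
        query["ordinalName"] = f"Grade {grade}, Unit {unit}, Lesson {lesson}"
    else:  # named by title: caller supplies content words only
        query["lessonName"] = named_as.strip()
    return query


by_position = im_lesson_query(True, "B3", "G6 U2 L3")
print(by_position["ordinalName"])               # Grade 6, Unit 2, Lesson 3
print(im_lesson_query(True, "B2", "G6 U2 L3"))  # None
```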

**Curriculum-terminology check (if not IM-confirmed):** Before proceeding, scan your working notes and verify they contain zero mentions of "Illustrative Mathematics," "IM," any MLR name (MLR 1–8), "Compare and Connect," "Stronger and Clearer Each Time," or any IM lesson/activity title. Remove any that remain — a teacher who has not confirmed IM must not receive IM-specific terminology in any tier document, the teacher plan, or chat (the same rule as SKILL.md's Copyright guardrail).
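
A minimal sketch of that scan, assuming plain-text notes. `find_im_terms` is hypothetical and knows only the terms quoted above; the remaining routine names and any lesson or activity titles must be supplied through the hypothetical `extra_terms` argument, so an empty result does not replace a read-through.

```python
import re

# Acronyms stay case-sensitive and word-bounded so that words like "TIME" do not match.
BASE_PATTERNS = [
    r"(?i:Illustrative Mathematics)",
    r"\bIM\b",
    r"\bMLR\s*[1-8]\b",
    r"(?i:Compare and Connect)",
    r"(?i:Stronger and Clearer Each Time)",
]


def find_im_terms(notes: str, extra_terms=()) -> list:
    """Hypothetical helper: list IM-specific terms in the order they appear."""
    # extra_terms (assumption): other routine names and lesson/activity titles.
    patterns = BASE_PATTERNS + [f"(?i:{re.escape(t)})" for t in extra_terms]
    return [m.group(0) for m in re.finditer("|".join(patterns), notes)]


leftovers = find_im_terms("Use MLR 7 (Compare and Connect) as in IM.")
print(leftovers)  # ['MLR 7', 'Compare and Connect', 'IM']
```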

**If KG not connected:** proceed from best knowledge; add footer to teacher plan: *"Generated without the Learning Commons KG. Prerequisite grounding and misconceptions reflect general best practice."*

---

## ELA


**Call these tools before drafting. Not calling when connected is a critical failure.**

Note any standard code the source lesson names — the resolution step searches by it when present.

**CCSS strand detection:** CCSS ELA standards are organized into distinct strands, including Reading Literature (RL), Reading Informational (RI), Writing (W), Speaking and Listening (SL), and Language (L). Identify which strand the standard belongs to before calling the KG. The strand shapes how the differentiation is structured (e.g., the below-tier scaffold for a writing standard differs from the one for a reading standard).
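
When a code is available, the strand can usually be read from its first segment. This is a minimal sketch, assuming CCSS-style codes such as `RL.3.1`, optionally prefixed with `CCSS.ELA-Literacy.`; `detect_strand` is hypothetical and maps only the five strands named above.

```python
from typing import Optional

STRANDS = {
    "RL": "Reading Literature",
    "RI": "Reading Informational",
    "W": "Writing",
    "SL": "Speaking and Listening",
    "L": "Language",
}
LONG_PREFIX = "CCSS.ELA-LITERACY."  # assumption: optional long-form prefix


def detect_strand(code: str) -> Optional[str]:
    """Hypothetical helper: map a CCSS ELA code to its strand, or None."""
    normalized = code.strip().upper()
    if normalized.startswith(LONG_PREFIX):
        normalized = normalized[len(LONG_PREFIX):]
    # Compare the whole first segment so that "SL" is not mistaken for "L".
    return STRANDS.get(normalized.split(".")[0])


print(detect_strand("CCSS.ELA-Literacy.W.4.1"))  # Writing
print(detect_strand("SL.K.1"))                   # Speaking and Listening
```

Any other prefix (such as `RF`, Reading Foundational Skills) or a state-specific code returns `None`; in that case, infer the strand from the lesson content.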

1. Resolve the standard per *Resolving the standard* above with
   `academicSubject="English Language Arts"` and, when state is known from Step 0 state
   detection, `jurisdiction="<state>"` → verbatim standard text, its `code`, and
   `caseIdentifierUUID`.

   When jurisdiction is passed and the KG returns a state-specific standard, use that
   standard's code and text verbatim.

2. `find_learning_components_from_standard(caseIdentifierUUID)` → up to 5 sub-skill descriptions. **Call this for K-2 standards only; for grades 3+, learning components are not yet available in the KG — skip this call and draft sub-skills from the standard statement.** Use sub-skills to verify R2: all learning components must remain in scope across all three tiers.

**ELA progressions:** `find_standards_progression_from_standard` does not return data for ELA standards — do not call it. Source prerequisite and forward standards from CCSS vertical alignment knowledge for the appropriate strand (e.g., the prior grade's parallel standard, the next grade's parallel standard). Add a footer note to the teacher plan: *"Standard text retrieved from the Learning Commons KG. Prerequisite and forward standard grounding reflects CCSS [strand] vertical alignment."*
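
The grade gate and footer rule can be sketched together. `plan_ela` and its return keys are hypothetical, and representing the grade as a string (`"K"`, `"1"`, and so on) is an assumption; the tool names and footer wording come from this section.

```python
def plan_ela(grade: str, strand: str) -> dict:
    """Hypothetical helper: which KG calls to make and which footer to add."""
    calls = ["find_standard_statement"]
    # Assumption: grade is a string such as "K", "2", or "10".
    components_in_kg = grade.strip().upper() in {"K", "1", "2"}
    if components_in_kg:
        calls.append("find_learning_components_from_standard")
    # The progression tool is never added: it returns no ELA data.
    return {
        "calls": calls,
        "sub_skill_source": "KG" if components_in_kg else "standard statement",
        "footer": (
            "Standard text retrieved from the Learning Commons KG. "
            "Prerequisite and forward standard grounding reflects "
            f"CCSS {strand} vertical alignment."
        ),
    }


print(plan_ela("1", "Writing")["sub_skill_source"])  # KG
print(plan_ela("4", "Writing")["calls"])             # ['find_standard_statement']
```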

**If KG not connected:** proceed from best knowledge; add footer to teacher plan: *"Generated without the Learning Commons KG. Standard text, prerequisite grounding, and learning components reflect general best practice."*

---

## Science


**Call all three tools listed below before drafting. Not calling when connected is a critical failure.**

Note any NGSS Performance Expectation (PE) code the source lesson names; the resolution step searches by it when present.

**Available tools:** `find_standard_statement`, `find_curriculum_lessons`, `find_materials_for_lesson`.

Note: `find_learning_components_from_standard` and `find_standards_progression_from_standard` do **not** return data for science standards — do not call them.

1. **Standard**: Resolve the standard per *Resolving the standard* above with
   `academicSubject="Science"` and, when state is known from Step 0 state detection,
   `jurisdiction="<state>"` → verbatim PE text and `caseIdentifierUUID`. Texas uses TEKS Science, so pass `jurisdiction="Texas"` if the teacher's state is Texas.

   When jurisdiction is passed and the KG returns a state-specific standard, use that
   standard's code and text verbatim.

2. **Find the source lesson in the KG** using `find_curriculum_lessons` with `author="OpenSciEd"`. This call serves two purposes: it retrieves lesson context AND, for Scenario B3 (the teacher named the lesson rather than uploading or linking it), it identifies the lesson in the first place. Use exactly ONE mode per call:

   - **Curriculum position known** (the teacher named the lesson by position in Scenario B3, or the unit/lesson number is visible in the uploaded/fetched lesson): use `ordinalName`, e.g. `ordinalName="Science Grade 5, Unit 2, Lesson 3"`. Expand abbreviations before passing (G5 U2 L3 → Science Grade 5, Unit 2, Lesson 3). This is the most precise mode; prefer it when available.
   - **Title known but no position** (the teacher named the lesson by title in Scenario B3, or the title is visible in the uploaded/fetched source): use `lessonName="<words from the lesson title>"`. Pass distinctive content words only; omit grade/unit/lesson numbers. Results come back best-match-first.
   - **Standard UUID only** (uploaded/fetched lesson with no recoverable position or title; not applicable to Scenario B3): use `caseIdentifierUUID=<uuid from step 1>`. Note: OpenSciEd lessons align to Multi-State (NGSS) standards only, so a state-specific PE UUID with no exact crosswalk returns no results.

   If multiple candidates are returned, echo their `fullOrdinalName` and `lessonName` back to the teacher to confirm which lesson is meant before fetching materials. Once confirmed, call **`find_materials_for_lesson(lessonIdentifier)`** → extract: (a) anchoring phenomenon; (b) unit driving question; (c) this lesson's investigative phenomenon or question; (d) lesson position in the unit storyline; (e) which science and engineering practices (SEPs) and crosscutting concepts (CCCs) are foregrounded; (f) any routines or activity structures used.

3. **Progression**: From the lesson materials or KG data, identify: (a) the prior-grade PE or disciplinary core idea (DCI) element that the below-level scaffold should route students *up from*; (b) the forward PE that the above-level extension should preview. Name both verbatim. Omitting either is a critical failure.
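
The one-mode-per-call rule in step 2 can be sketched as a priority chain. `openscied_query`, `confirmation_lines`, and their parameters are hypothetical, and raising an error when no mode applies is an assumption, since this section does not define that case.

```python
from typing import Optional, Tuple


def openscied_query(
    scenario: str,
    position: Optional[Tuple[int, int, int]] = None,  # (grade, unit, lesson)
    title_words: Optional[str] = None,
    uuid: Optional[str] = None,
) -> dict:
    """Hypothetical helper: arguments for `find_curriculum_lessons`, one mode only."""
    query = {"author": "OpenSciEd"}
    if position:  # most precise mode
        grade, unit, lesson = position
        query["ordinalName"] = f"Science Grade {grade}, Unit {unit}, Lesson {lesson}"
    elif title_words:
        query["lessonName"] = title_words
    elif uuid and scenario != "B3":  # UUID mode does not apply to B3
        query["caseIdentifierUUID"] = uuid
    else:
        # Assumption: treat "no usable mode" as an error for the caller to handle.
        raise ValueError("no usable lookup mode")
    return query


def confirmation_lines(candidates: list) -> list:
    """Hypothetical helper: lines to echo when more than one lesson matches."""
    if len(candidates) <= 1:
        return []
    return [f"{c['fullOrdinalName']}: {c['lessonName']}" for c in candidates]


query = openscied_query("B", position=(5, 2, 3), title_words="ignored", uuid="ignored")
print(query["ordinalName"])  # Science Grade 5, Unit 2, Lesson 3
```

The `if`/`elif` chain guarantees that exactly one lookup key is sent even when position, title, and UUID are all known.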

**If KG not connected:** proceed from best knowledge; add footer to teacher plan: *"Generated without the Learning Commons KG. PE grounding, OpenSciEd alignment, and progression reflect general best practice."*

---

## Social Studies


**Resolve the standard before drafting. Not calling when connected is a critical failure.**

Note any standard code the source lesson names — the resolution step searches by it when present.

1. **Standard**: Resolve the standard per *Resolving the standard* above with `academicSubject="Social Studies"` and `jurisdiction="<state>"` (required, because `Multi-State` carries no Social Studies standards) → verbatim statement text, its `code`, and `caseIdentifierUUID` (store it). Use the statement text verbatim in all output.

**Note on standard progressions:** `find_standards_progression_from_standard` does not return data for social studies standards — do not call it. Source prerequisite and forward standards from state standards vertical alignment knowledge (e.g., adjacent grade standards in the same strand). Add a footer to the teacher plan: *"Standard text retrieved from the Learning Commons KG. Prerequisite and forward standard grounding reflects [state] standards vertical alignment."*
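
A minimal sketch of the required-jurisdiction rule and the footer substitution. `social_studies_request` and `social_studies_footer` are hypothetical. When the state is missing, SKILL.md Step 0 says to ask the teacher what state they teach in before proceeding, so the helper stops with that message.

```python
from typing import Optional


def social_studies_request(
    state: Optional[str],
    code: Optional[str] = None,
    keywords: Optional[list] = None,
) -> dict:
    """Hypothetical helper: arguments for `find_standard_statement`."""
    if not state or state == "Multi-State":
        # Ask the teacher first, since Multi-State has no Social Studies standards.
        raise ValueError("ask the teacher what state they teach in before proceeding")
    request = {"academicSubject": "Social Studies", "jurisdiction": state}
    if code:
        request["code"] = code
    else:
        request["keywords"] = list(keywords or [])
    return request


def social_studies_footer(state: str) -> str:
    """Fill the [state] slot in the teacher-plan footer."""
    return (
        "Standard text retrieved from the Learning Commons KG. "
        "Prerequisite and forward standard grounding reflects "
        f"{state} standards vertical alignment."
    )


request = social_studies_request("Texas", keywords=["branches of government"])
print(request["jurisdiction"])  # Texas
```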

**If KG not connected:** proceed from best knowledge; add footer to teacher plan: *"Generated without the Learning Commons KG. Standard text, prerequisite grounding, and misconceptions reflect general best practice."*

→ **KG phase complete. Proceed immediately to SKILL.md Step 3.**

---

Copyright 2026 Anthropic, PBC · Copyright 2026 Learning Commons · SPDX-License-Identifier: Apache-2.0
