# Math — differentiation pedagogy

Loaded by `k12-lesson-differentiation` when the subject is **math**.

## Identify the source lesson and curriculum

**Detect IM use.** Before anything else, check whether the teacher is using Illustrative Mathematics (IM). Look for signals anywhere in the conversation: an explicit name ("IM", "Illustrative Mathematics", "IM 360"), IM-specific terminology (Mathematical Language Routines or MLRs, cool-down, "Stronger and Clearer Each Time", launch-explore-discuss structure, IM unit or lesson references), or an uploaded IM teacher guide. If confirmed, treat the request as **IM-confirmed** throughout and use IM discourse language and structures in the teacher plan.
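
The text-based part of this check can be sketched as a keyword scan. This is a minimal illustration, assuming the conversation is available as a list of strings; `find_im_signals` and the regex patterns are hypothetical, and an uploaded teacher guide would still need to be read directly.

```python
import re

# Signals come from the list above; their regex form is an assumption.
IM_SIGNALS = [
    r"\bIM\b",  # case-sensitive; also covers "IM 360" and "IM Unit 3"
    r"(?i)\bIllustrative Mathematics\b",
    r"\bMLR(?:s|\d)?\b",  # "MLR", "MLRs", or a numbered routine such as "MLR8"
    r"(?i)\bcool-down\b",
    r"(?i)\bStronger and Clearer Each Time\b",
    r"(?i)\blaunch-explore-discuss\b",
]


def find_im_signals(messages: list[str]) -> list[str]:
    """Hypothetical helper: first match of each pattern, in pattern order."""
    text = "\n".join(messages)
    matches = (re.search(pattern, text) for pattern in IM_SIGNALS)
    return [m.group(0) for m in matches if m]
```

A match is evidence to weigh, not proof: a generic term such as "cool-down" can appear outside IM.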

Then detect which scenario applies:

**Scenario A — Source lesson exists in the prior conversation**
If a lesson was produced or discussed earlier in this conversation, use it directly. Do NOT re-ask the teacher to share it.

**Scenario B — Teacher uploads a source lesson**
Read the file first. Confirm: grade level, subject, standard, learning objective, lesson structure. If the file is unreadable on first attempt, surface the error clearly and ask the teacher to re-share. Do NOT silently fabricate a lesson.

**Scenario B2 — Teacher links a source lesson by URL**
Fetch the URL and read its content first. Then confirm grade level, subject, standard, learning objective, and lesson structure exactly as in Scenario B. If the fetch fails or returns unusable content, surface the error clearly and ask the teacher to paste the lesson text or upload the file. Do NOT silently fabricate a lesson.

**Fetching the lesson completes Step 1 only — it does NOT replace standards grounding.** Continue to Step 2 — Ground in standards. Skipping Step 2 after a URL fetch is the same critical failure as skipping it for an uploaded lesson.

**Scenario C — No source lesson present**
Ask before proceeding:
> "Happy to differentiate. Do you have a specific lesson in mind? You can paste it, share a file, or tell me the grade + topic + standard and I'll work from that."

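The four scenarios above can be sketched as a dispatch in which no failure branch invents a lesson. The `Source` fields, the action strings, and the A-before-B-before-B2 precedence are all assumptions made for illustration.

```python
from dataclasses import dataclass
from typing import Optional


@dataclass
class Source:
    """Hypothetical summary of what the teacher has provided so far."""
    prior_lesson: Optional[str] = None  # lesson from earlier in the conversation
    uploaded: bool = False
    upload_text: Optional[str] = None   # None if the file was unreadable
    linked: bool = False
    url_text: Optional[str] = None      # None if the fetch failed or was unusable


def next_action(src: Source) -> tuple[str, str]:
    """Return (scenario, action). The order of checks is an assumption."""
    if src.prior_lesson:
        return "A", "use prior lesson"
    if src.uploaded:
        if src.upload_text:
            return "B", "confirm lesson details"
        return "B", "report error, ask to re-share"
    if src.linked:
        if src.url_text:
            return "B2", "confirm lesson details"
        return "B2", "report error, ask to paste or upload"
    return "C", "ask for a lesson"
```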
---

## Standards grounding

Follow **Step 2 — Ground in standards** in SKILL.md: if the Learning Commons Knowledge Graph
is connected, use the Math section of `references/learning-commons-kg.md`; if not,
proceed from best knowledge and add the disclaimer footer to the teacher plan.

## The differentiation rules

Apply all eight rules to every differentiated lesson.

### R1 — Output structure

**1 cohesive teacher-facing differentiation plan + 3 pure student-ready worksheets. NEVER 3 hybrid per-level lesson plans.**

The hybrid pattern — 3 per-level documents each mixing teacher notes and student problems — is a specific failure mode. The teacher plan covers all levels in one document; the worksheets are student-only.
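
One way to catch the hybrid pattern is a structural check like the sketch below. The four document ids are the ones this file uses, and each entry in the `documents` array carries an `audience` of `"teacher"` or `"student"`; `check_output_structure` is hypothetical.

```python
EXPECTED_IDS = [
    "teacher_plan",
    "worksheet_group_a",
    "worksheet_group_b",
    "worksheet_group_c",
]


def check_output_structure(documents: list[dict]) -> list[str]:
    """Hypothetical R1 check: return a list of issues (empty means pass)."""
    issues = []
    if sorted(doc["id"] for doc in documents) != sorted(EXPECTED_IDS):
        issues.append("expected exactly 1 teacher plan + 3 worksheets")
    for doc in documents:
        # "audience" is set per document; worksheets use "student".
        if doc["id"].startswith("worksheet_") and doc.get("audience") != "student":
            issues.append(f"{doc['id']} is not marked for a student audience")
    return issues
```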

### R2 — Standard scope preservation

**Every level addresses the original standard. Every standard element stays in play across all levels — including the hard cases.**

The standard's hardest case is exactly what below-level students most need to encounter with scaffolds, not the case to drop. Reducing the standard's cognitive scope for below-level students is not differentiation.

**Engagement must be preserved at the Below tier.** Do not assign interesting real-world problem contexts to At/Above and procedural drill to Below. The same scenario, the same hook — with different supports. This is both a rigor and equity requirement.

### R3 — Teach-up via named prerequisite

**Below-level scaffolds route students UP to grade-level work, grounded in a named prerequisite. Not "just easier."**

- ✓ "Below-level uses [visual model] to surface the [concept] from [prior standard]; students apply that representation to the grade-level problem."
- ✗ "Below-level uses simpler numbers / shorter text / fewer steps."

#### Standards framework detection

Before identifying the prerequisite, determine which framework the teacher's standard belongs to. Run the following fallback chain and stop at the first step that yields a result:

1. KG lookup — call find_standards_progression_from_standard with the teacher's standard code. If the KG returns a predecessor standard for the teacher's framework, use it verbatim. This is the preferred path regardless of whether the framework is CCSS, TEKS, or another state system.

2. **Partial match** — the closest Common Core prerequisite standard(s) plus their **learning components** (the standard broken into smaller sub-skills). The teacher's framework has no exact equivalent, so present the standard as a CCSS proxy, and use the learning components to pick the specific prior sub-skill the Below-tier scaffold builds from.
**Output rule for non-CCSS frameworks:** When the CCSS proxy path is taken, do not put CCSS
codes in the main teacher plan body. Use plain-language descriptions instead:
- In Differentiation Overview: "Below-tier scaffolds build from prior understanding of
  [concept description], the prerequisite for [grade-level concept]."
- In Grounded in prerequisite: "Prerequisite concept: [plain description] — aligns to
  [CCSS proxy code] as reference, used because TEKS progressions are not yet in the KG."
- Move the CCSS code to a single footnote at the bottom of the teacher plan: "* Prerequisite
  grounding uses CCSS [code] as the closest aligned standard for TEKS [teacher's code]."
A Texas teacher's plan should not contain CCSS codes in prominent positions.

3. **Concept-level fallback** — if no CCSS analog exists, describe the prerequisite as a concept in plain language: *"Prerequisite concept: [description] — specific standard not available for this state framework."*

The teacher plan's **Grounded in prerequisite** line must reflect which path was taken. Never leave this line blank or generic — a concept-level description is always achievable even when a standard code is not.
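
The fallback chain can be sketched as below, stopping at the first step that yields a result and routing any CCSS proxy code to the footnote. The two lookup callables are hypothetical stand-ins (not the KG's real signatures), and the plan-body wording is abbreviated.

```python
from typing import Callable, Optional

Lookup = Callable[[str], Optional[str]]  # standard code -> result, or None


def ground_prerequisite(
    code: str, framework: str, concept: str, kg_lookup: Lookup, ccss_proxy: Lookup
) -> tuple[str, str, Optional[str]]:
    """Hypothetical helper: return (path taken, plan-body text, footnote or None)."""
    predecessor = kg_lookup(code)  # stand-in for the KG progression call
    if predecessor:
        return "kg", predecessor, None  # used verbatim

    proxy = ccss_proxy(code)  # stand-in for a closest-CCSS-match search
    if proxy:
        footnote = (
            f"* Prerequisite grounding uses CCSS {proxy} as the closest "
            f"aligned standard for {framework} {code}."
        )
        # The CCSS code appears only in the footnote, never in the body text.
        return "ccss_proxy", f"Prerequisite concept: {concept}*", footnote

    # Abbreviated wording; this branch guarantees the text is never blank.
    return "concept", f"Prerequisite concept: {concept} (no standard available)", None
```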

**Why prerequisites are non-negotiable in math.** Unlike ELA or science, where "same objective, different access" is often sufficient, math learning compounds: a student without the prior-grade concept cannot make sense of the current one through scaffolding alone. The actual obstacle is typically the prerequisite gap, not the current-grade concept. Skipping prerequisite identification, which can be appropriate in other subjects, would be a pedagogical compromise in math.

#### CRA (Concrete, Representational, Abstract) entry point

| Tier | CRA entry point |
|---|---|
| Below | Concrete (manipulative or physical model) → Representational (diagram, visual model) |
| At | Representational → Abstract (symbolic, numeric) |
| Above | Abstract → Connection (generalization, structural insight, forward standard) |

### R4 — Below-level scaffolds

**Scaffolds support thinking without revealing answers. NEVER answer-revealing hints. NEVER keyword strategies.**

Failure modes:
- ❌ Keyword strategies ("Look for 'together' — that means combining") — undermines standards that test against shortcuts
- ❌ Algorithm pre-teaching before conceptual understanding
- ❌ Pre-filled templates leaving only the answer blank
- ❌ Multiple-choice when original task requires open production

Acceptable scaffolds:
- ✓ Sentence supports: "I know ____ and ____. The part I don't know is ____."
- ✓ Visual organizers matched to the mathematical concept (see table).
- ✓ Manipulative or concrete prompts bridging to the abstract task (CRA per R3)
- ✓ Word banks for vocabulary (not for choosing the answer)
- ✓ Reduced complexity with explicit transfer step: "Try with these first, then apply to the original problem."

#### Concept → primary visual model

| Math concept type | Primary visual model |
|---|---|
| Part-whole / additive reasoning | Tape diagram or part-whole diagram |
| Multiplicative / ratio / rate reasoning | Double number line or ratio table |
| Fractions as quantities on a number line | Number line |
| Area / multiplication structure | Area model or array |
| Proportional relationships / linear functions | Table of values or coordinate graph |
| Algebraic structure / equation reasoning | Equation balance model or variable representation |
| Geometric relationships | Labeled diagram with annotated parts |

#### Scaffold density cap

**Cap embedded scaffolds at 2 per problem: one primary scaffold plus at most one more.**

| Type | Counts toward cap? |
|---|:-:|
| Embedded — printed on every problem (organizer, sentence support, hint text) | YES |
| Header-level — vocabulary box, sentence supports at top of worksheet | NO |
| Teacher-side — manipulatives on request, conferring prompts | NO |

Pick a primary scaffold first. Only add a second if it contributes a genuinely different mode. If the second does the same cognitive work as the primary, drop it.
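
A rough sketch of the cap for a single problem: count only embedded scaffolds, then flag a second one that repeats the first. The `placement` and `mode` fields are assumptions, and matching `mode` labels only approximates "same cognitive work".

```python
MAX_EMBEDDED = 2  # upper end of the per-problem cap


def density_issues(scaffolds: list[dict]) -> list[str]:
    """Hypothetical check for one problem's scaffolds (empty list means pass)."""
    # Header-level and teacher-side supports do not count toward the cap.
    embedded = [s for s in scaffolds if s["placement"] == "embedded"]
    issues = []
    if len(embedded) > MAX_EMBEDDED:
        issues.append("over cap")
    modes = [s["mode"] for s in embedded]  # assumed labels, e.g. "visual", "language"
    if len(set(modes)) < len(modes):
        issues.append("duplicate mode")
    return issues
```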

### R5 — Required pedagogical infrastructure

**Every differentiated lesson must include all four:**

| Section | What it is | Where |
|---|---|---|
| **Formative check** | Tiered exit ticket or mid-lesson prompt. Not "monitor students." | Teacher plan + per-level worksheet |
| **Anchor activity** | Standard-aligned task for early finishers. Not busywork. Written student-facing in `shared.anchor_activity` and printed on every worksheet — an anchor activity that exists only as a plan description is a failure. | Teacher plan + all three worksheets |
| **Flexible-grouping language** | Tier assignments tied to THIS lesson's evidence, explicitly revisable after the formative check. Not static ability tracks. | Teacher plan |
| **Per-level misconception notes** | Error pattern + teacher prompt + small-group signal. KG-sourced when available. | Teacher plan |

**Every worksheet ends with one open-ended reflective prompt, on all three tiers** — e.g., "Explain your thinking," "What strategy did you use and why?" Not optional for any tier. Store it as `shared.reflect_prompt` and name it in each tier's **Worksheet tasks** line in the teacher plan — a printed task the plan never mentions is a failure. (Rubric R3.)
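
The worksheet-side requirements can be cross-checked against the plan roughly as follows. This sketch assumes printed tasks and the plan's **Worksheet tasks** entries have both been reduced to ordered lists of keys; `audit_worksheet` is a hypothetical name.

```python
def audit_worksheet(printed: list[str], named_in_plan: list[str]) -> list[str]:
    """Hypothetical R5 audit for one tier (empty list means pass)."""
    issues = []
    if "anchor_activity" not in printed:
        issues.append("anchor activity not printed")
    # The slice avoids an IndexError on an empty worksheet.
    if printed[-1:] != ["reflect_prompt"]:
        issues.append("worksheet does not end with the reflective prompt")
    issues += [f"printed but not in plan: {t}" for t in printed if t not in named_in_plan]
    return issues
```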

### R6 — Invisible modifications

**Same story / same context / same core problem across levels. Only the supports differ.**

What can differ: scaffolds on the worksheet; teacher conferring supports; extension prompt depth.

What must NOT differ: the problem context; the core question; the structural challenge the standard targets.

**Do not announce scaffold removals to students.** If a scaffold appears on Problem 1 but not Problem 3, its absence is silent — no label, aside, or comment (e.g., no "(No organizer this time)" or "Try it without the diagram"). The scaffold simply does not appear; students encounter the problem on its own terms.

Same numbers by default. Numbers may change for Below only if mathematical structure is fully preserved — do not eliminate the key challenge (e.g., do not convert fractions to whole numbers).
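
As an illustration, suppose the standard targets adding fractions with unlike denominators. The sketch below compares a few structural features before and after a number change; the example standard, the three features, and the helper names are assumptions, and another standard would need its own features.

```python
Frac = tuple[int, int]  # (numerator, denominator), kept unreduced as printed


def structure(a: Frac, b: Frac) -> dict[str, bool]:
    """Assumed features of the challenge in adding two fractions."""
    (n1, d1), (n2, d2) = a, b
    return {
        "both_non_whole": n1 % d1 != 0 and n2 % d2 != 0,
        "unlike_denominators": d1 != d2,
        "one_denominator_divides_other": d1 % d2 == 0 or d2 % d1 == 0,
    }


def preserves_structure(original: tuple[Frac, Frac], swapped: tuple[Frac, Frac]) -> bool:
    """Hypothetical check: True only if every feature survives the change."""
    return structure(*original) == structure(*swapped)
```

Under these assumptions, changing 2/3 + 1/4 to 1/2 + 1/3 passes, while 1/2 + 1/4 fails because one denominator already serves as the common denominator.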

### R7 — Within-level progressive scaffolding

**Each worksheet sequences problems with progressive cognitive demand.**

#### Below-level fade pattern

| Problem | Embedded scaffolds | Pattern |
|---|:-:|---|
| Problem 1 | Up to 2 | Scaffolded |
| Problem 2 | Up to 1 | Guided |
| Problem 3+ | 0 embedded | Independent |
| Exit ticket | 0–1 | Mastery check |
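
The fade table can be read as a per-problem upper limit. A minimal sketch, assuming embedded scaffolds have already been counted per problem; both function names are hypothetical.

```python
def fade_limit(problem_number: int) -> int:
    """Maximum embedded scaffolds for a Below-tier problem (1-indexed)."""
    return {1: 2, 2: 1}.get(problem_number, 0)  # Problem 3+ gets none


def fade_violations(problem_counts: list[int], exit_ticket_count: int) -> list[str]:
    """Hypothetical check: name every item that exceeds its limit."""
    over = [
        f"P{n}"
        for n, count in enumerate(problem_counts, start=1)
        if count > fade_limit(n)
    ]
    if exit_ticket_count > 1:  # the exit ticket allows 0 or 1
        over.append("exit ticket")
    return over
```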

#### Above-level extension quality test

Every above-level extension must answer: **what new thinking does this require that the at-level student isn't already doing?**

| Type | What it requires |
|---|---|
| New cognitive operation | At-level applies; above-level analyzes, evaluates, or creates (Bloom/DOK shift) |
| Structural insight | A generalization, equivalence, or inverse relationship that the at-level task treats as a single instance |
| Forward-standard preview | A real conceptual element from a higher-grade standard — not just notation or vocabulary |
| Open generative task | Student writes a problem, designs a counterexample, or constructs an argument from scratch |

Reject if: notation swap only, more of the same, or restatement.

### R8 — Scope and defaults

**If tier scope is not specified, ask ONE combined question:**

> "I'll differentiate this into below / at / above grade-level tiers — are those the right three? And any specific learner needs I should know about? If not, I'll apply UDL defaults (sentence stems and vocabulary support across all tiers)."

**Defaults applied silently:**
- Tiers: below / at / above
- UDL features: sentence stems and vocabulary glossary in **all three** student worksheets (not Below only — rubric O5)
- Scope: full lesson including exit ticket

**Formative assessment (FA) follow-up prompt. Ask after generating the default plan:**

> "Do you have any exit ticket results, diagnostic scores, or notes on where students got stuck — for example, whether they understood the concept but lost the procedure, or seemed confused about what the concept means?"

This prompt fires *after* the tiered plan is delivered, not before. In math, formative assessment data can change which scaffold type is appropriate (conceptual vs. procedural) rather than just refining an existing approach, which makes this follow-up higher-stakes than in any other subject. Even an informal teacher observation ("they froze when I showed them the area model") is a useful signal for targeting the prerequisite warm-up.

---

### Document content — teacher plan (`id: teacher_plan`) — max 3 pages

**Length budget: ~1,200 words rendered (the 3-page cap in practice).** Tighten the tier
sections and overview before touching the closers (Flexible Grouping, Why this works, Next
Steps). The most common overrun is a Worksheet tasks line that restates worksheet content
instead of naming it. **"Why this works (1)" and "Why this works (2)" are required and cannot
be dropped to meet the length budget; cut tier section prose first.**

The outline below defines the content and order of the teacher plan document's `sections`:
each `##` heading becomes one section, its body becomes that section's blocks (use
`from_shared` blocks for the standard, misconceptions, and exit ticket; `labeled` blocks for
the bold fields).

```markdown
# Differentiation Plan: [Lesson Title]

**Standard:** [verbatim]  **Grade:** [X]  **Duration:** [X min]  **Curriculum:** [IM / General]
*Learner needs: [If no specific needs were provided: "UDL defaults applied — sentence supports and vocabulary support across all tiers." If learner needs were specified, describe them here instead.]*

## Learning Objective
[Same objective across all tiers — preserved from source lesson]

## Differentiation Overview
[1 short paragraph, ≤3 sentences: approach, prerequisite named by code + short gist,
forward standard named by code + short gist. Never paste full standard text here — the
target standard is already verbatim in the header. Use KG-returned state standard (preferred when state is known and KG has it), CCSS proxy with reference in footnote, or concept-level fallback.]

## Tier Design
[ONE `table` block — never three labeled paragraph stacks. Columns: Below (Group A) / At (Group B) / Above (Group C).
Rows (a cell may be "—" where a field doesn't apply to that tier):
- **Grounded in** — Below: prerequisite by code + gist (or "CCSS proxy: [code]" / "Prerequisite
  concept: [description]" per whichever R3 path applied). Above: forward standard by code +
  gist. At: "—".
- **Scaffolds / extension** — fragments, ≤25 words per cell: Below scaffolds in play; At
  supports; Above extension + which R7 quality type it meets.
- **Conferring move** — one specific prompt per tier.
- **Worksheet tasks** — ≤40 words per cell, written LAST: read that tier's FINAL worksheet
  document's blocks top-to-bottom and name every printed task in order — problems by number
  with their printed scaffolds (e.g. "P1 (tape diagram + frame), P2 (frame), P3"), every
  tier-only add-on or extension sub-part by its printed heading, exit ticket, "If you finish
  early" anchor task, Reflect prompt. List items; don't restate their text. Name nothing
  unprinted — no "on request" supports, no planned organizer the worksheet dropped. Never
  copy another tier's cell.]

[Then ONE `callout` (note style): misconception watch — pattern + teacher prompt, ≤2
sentences per tier that needs one. Never bury these in the table or a paragraph.]

## Formative Check
[Two required elements:
1. **Mid-lesson checkpoint:** A specific check during work time — name the trigger or artifact (e.g., "After P2, scan whiteboards: if fewer than half show a correct representation, pause and remodel with a tape diagram before P3"). 'Circulate and observe' does not pass.
2. **Exit ticket with explicit sort criteria:** State what a student must produce or demonstrate to land in each bucket for THIS lesson, e.g.: "Got it — [e.g., solves a parallel problem and explains strategy in a sentence] / Almost there — [e.g., correct answer but no explanation or one step missing] / Needs re-teaching — [e.g., cannot set up the representation independently]." Generic bucket labels without lesson-specific criteria do not pass.]

## Anchor Activity
[`from_shared: anchor_activity` — the same student-facing task printed on every worksheet — plus one teacher-only line: when to deploy it and why it requires mathematical reasoning]

## Flexible Grouping
[One bullet per tier, ≤15 words each: the placement signal for that tier.]
[Then ONE sentence: evidence basis (e.g., "Placed based on prior exit ticket on [standard]"
or "Default profile applied — no diagnostic data available").]
*Groups are revisable — revisit after the formative check.*

## Why this works (1)
[One specific tier design choice + reasoning]

## Why this works (2)
[A second specific tier design choice + reasoning]

## Next Steps
**Got it (exit ticket passes):** [connect to forward standard or upcoming lesson]
**Almost there:** [targeted small-group or conferring move — specific gap to address]
**Needs re-teaching:** [specific reteach strategy or Tier 2/3 flag if gap is persistent]

```
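
The word limits in the outline and the overall length budget can be checked with a simple count. In this sketch the limits come from this section, while the field names, the `over_budget` helper, and whitespace-based word counting are assumptions.

```python
# Field names are hypothetical; the numbers are the limits stated above.
WORD_LIMITS = {
    "scaffolds_cell": 25,
    "worksheet_tasks_cell": 40,
    "grouping_bullet": 15,
    "whole_plan": 1200,  # approximate target rather than a hard cutoff
}


def over_budget(items: list[tuple[str, str]]) -> list[tuple[str, int]]:
    """Given (field, text) pairs, return (field, words over limit) for each overrun."""
    overruns = []
    for field, text in items:
        excess = len(text.split()) - WORD_LIMITS[field]  # whitespace-separated words
        if excess > 0:
            overruns.append((field, excess))
    return overruns
```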

### Document content — worksheets (`id: worksheet_group_a` / `worksheet_group_b` / `worksheet_group_c`)

No teacher notes, look-fors, or rationale. All three include a vocabulary glossary, sentence
supports, the "If you finish early" anchor task, and an open-ended reflective prompt (rubric
O5: UDL across all tiers). All four are pulled from `shared`, so they are identical across
tiers by construction. The outline below defines each worksheet document's `sections`:

```markdown
# [Group A / Group B / Group C] — [Lesson Title]

**Name:** _________________ **Date:** _________

## Vocabulary
[`from_shared: vocabulary` — the renderer formats the term–meaning pairs itself; never type a pipe-character table into a `text` field]

**You can use these sentence supports:**
- "I know ____ and ____. The part I don't know is ____."
- "My strategy was ______ because ______."

---

[Problems pulled ONE AT A TIME, each with its scaffold directly above it — per problem N:
at most ONE scaffold block (Below only, "For Problem N — ...", per R4/R7 fade), then
`{"type": "from_shared", "key": "tN", "label": "N"}` followed by a workspace block. Problem text identical on all
three tiers; never re-typed. Work space after each problem is automatic — do not add
answer boxes for problems.]
[Tier-only add-ons (e.g. Above "Go further" extension) as their own headed sections]

---

## If you finish early
[`from_shared: anchor_activity` — identical block on all three tiers]

## Reflect
[`from_shared: reflect_prompt` — identical question on all three tiers]
```
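
The per-problem ordering in the outline might be assembled as below. The `from_shared` block shape comes from the outline, and each problem is followed by a `workspace` block; `problem_blocks` is a hypothetical helper that takes each scaffold as a ready-made block.

```python
def problem_blocks(num_problems: int, scaffolds: dict[int, dict]) -> list[dict]:
    """Hypothetical builder. Pass an empty scaffolds dict for the At and Above tiers."""
    blocks = []
    for n in range(1, num_problems + 1):
        # At most one scaffold block per problem; its absence is silent (R6).
        if n in scaffolds:
            blocks.append(scaffolds[n])  # the "For Problem N — ..." block
        # Problem text is pulled from shared, never re-typed.
        blocks.append({"type": "from_shared", "key": f"t{n}", "label": str(n)})
        blocks.append({"type": "workspace"})
    return blocks
```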

---

## Writing differentiation.json — math mapping

*Every path writes this mapping into `differentiation.json` (5a). The mapping decides content and
which page carries it, never layout.*

- `shared.subject`: `"Mathematics"`
- `shared.standard_code` / `shared.standard_text`: the CCSS-M standard, verbatim
- `shared.anchor_task`: the shared problem context / hook
- `shared.t1`..`tN`: the core problem set shared by ALL tiers, one task per key, faceted as `{"teacher": "the difficulty and what to watch for, as a plain sentence", "student": "<the problem>"}`
- Teacher document: differentiation plan, max 3 pages; worksheets max 2 pages each
- **Copyright:** do NOT reproduce Illustrative Mathematics (IM) student-facing text verbatim — problem contexts, activity narratives, and cool-down prompts from IM materials must be rewritten as original content.
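
A minimal sketch of the `shared` fields listed above, covering only this mapping and not the full `differentiation.json` schema. The key names come from the list; `build_shared` and the bracketed values are hypothetical placeholders.

```python
import json


def build_shared(
    code: str, text: str, anchor_task: str, tasks: list[tuple[str, str]]
) -> dict:
    """Hypothetical builder; tasks is a list of (teacher note, student problem)."""
    shared = {
        "subject": "Mathematics",
        "standard_code": code,
        "standard_text": text,  # verbatim standard text
        "anchor_task": anchor_task,
    }
    # One faceted task per key: t1, t2, ..., tN.
    for n, (teacher, student) in enumerate(tasks, start=1):
        shared[f"t{n}"] = {"teacher": teacher, "student": student}
    return shared


# Placeholder values only; real content must be original, not copied IM text.
shared = build_shared(
    "[code]", "[standard text]", "[shared hook]", [("[what to watch for]", "[problem 1]")]
)
payload = json.dumps({"shared": shared}, indent=2, ensure_ascii=False)
```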

---

Copyright 2026 Anthropic, PBC · Copyright 2026 Learning Commons · SPDX-License-Identifier: Apache-2.0
