# Output contract — k12-lesson-differentiation

Loaded by `k12-lesson-differentiation` at Step 5, before making any document, on every path. Every
rule here is a hard requirement for the CONTENT of the four documents (the teacher plan and the
three tier documents). How the documents look is decided by the path
(`rendering/claude-artifact.md` or `rendering/docx.md`), not here.

## Density rules — hard requirements for every document

Teachers consistently flag dense walls of text. Structure beats prose:

- A paragraph is at most 3 sentences. If it runs longer, split it, list it, or set parallel items
  side by side.
- Bullets are fragments: one idea each, ≤ ~15 words, never clauses chained with semicolons.
- Parallel tier content (Below / At / Above doing the same phase differently) sits side by side for
  comparison, ≤ ~25 words each, never as three back-to-back multi-sentence paragraphs.
- An aside longer than one sentence (misconception watch-fors, confer prompts, deployment guidance)
  is set apart as its own note, not buried in a paragraph.
- Quote the standard verbatim exactly once. Everywhere else — prerequisite grounding, forward
  connections — reference by code plus a gist of ten words or fewer; never re-paste full standard
  text.
- A section that runs past about half a page of continuous prose must be restructured (table,
  bullets, or split into two sections) before any document is made.
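
The countable rules above can be sketched as a lint pass. This is a minimal sketch, assuming draft
content is available as `(kind, text)` pairs; the block kinds, `count_sentences`, and
`density_problems` are hypothetical names, and the "~15" and "~25" targets are treated as hard caps.

```python
import re

MAX_SENTENCES = 3
# Assumption: the approximate word targets are enforced as hard caps.
MAX_WORDS = {"bullet": 15, "tier_cell": 25}  # hypothetical block kinds


def count_sentences(text: str) -> int:
    # Assumption: a sentence ends at . ! or ? (plus closing quotes) before whitespace or the end.
    # Abbreviations such as "e.g." are overcounted.
    return len(re.findall(r"[.!?]+[\"')]*(?=\s|$)", text))


def density_problems(blocks: list[tuple[str, str]], standard_text: str) -> list[str]:
    """Hypothetical helper: report density-rule violations in (kind, text) blocks."""
    problems = []
    for index, (kind, text) in enumerate(blocks):
        if kind == "paragraph" and count_sentences(text) > MAX_SENTENCES:
            problems.append(f"block {index}: paragraph has more than {MAX_SENTENCES} sentences")
        if kind in MAX_WORDS and len(text.split()) > MAX_WORDS[kind]:
            problems.append(f"block {index}: {kind} has more than {MAX_WORDS[kind]} words")
        if kind == "bullet" and ";" in text:
            problems.append(f"block {index}: bullet chains clauses with a semicolon")
    # The full standard text must occur exactly once across the blocks passed in.
    quotes = sum(text.count(standard_text) for _, text in blocks)
    if quotes != 1:
        problems.append(f"standard quoted {quotes} times, expected exactly 1")
    return problems
```

The half-page and aside rules depend on layout and judgment, so the sketch leaves them to a read-through.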

## Cross-check before making any document

Run ALL checks first. Do not make any document until every item passes.

**O6 — Artifact alignment (both directions):**
1. **Plan → tier documents.** List every task the plan says students do — tier problems/tasks, exit
   ticket, the anchor activity, anything assigned to "early finishers." Each must have a printed
   student-facing block on at least one tier document (the anchor activity on all three, via
   `from_shared: anchor_activity`). A task that exists only as a plan description fails.
2. **Tier documents → plan.** For each tier document, list every printed task: each problem/task,
   the extension and each of its printed sub-parts, anything printed on one tier only, the exit
   ticket, "If you finish early," and "Reflect." Each must appear in that tier's **Worksheet tasks**
   line in the plan, with its scaffold named (e.g., "P1 (tape diagram + sentence support)", not just
   "P1"). Three things fail: a printed task the plan never names, a named scaffold the worksheet
   does not print, and a plan line naming a task or organizer no tier document prints.
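
Both directions reduce to set comparisons. A minimal sketch, assuming the plan and the worksheets
have already been reduced to task names mapped to sets of scaffold names; `alignment_problems`, its
parameters, and the lowercase tier keys are hypothetical, and only `anchor_activity` comes from the
rule above.

```python
TIERS = ("below", "at", "above")  # hypothetical tier keys
TaskMap = dict[str, set[str]]  # assumed shape: task name -> scaffold names


def alignment_problems(
    assigned: set[str], plan_lines: dict[str, TaskMap], printed: dict[str, TaskMap]
) -> list[str]:
    """Hypothetical O6 check.

    assigned:   every task the plan says students do
    plan_lines: each tier's Worksheet tasks line
    printed:    what each tier document actually prints
    """
    problems = []
    printed_anywhere = set().union(*(printed[tier] for tier in TIERS))

    # Direction 1: plan -> tier documents.
    for task in sorted(assigned - printed_anywhere):
        problems.append(f"plan task never printed: {task}")
    for tier in TIERS:
        if "anchor_activity" not in printed[tier]:
            problems.append(f"{tier}: anchor_activity not printed")

    # Direction 2: tier documents -> plan, including scaffolds.
    for tier in TIERS:
        named, shown = plan_lines[tier], printed[tier]
        for task in sorted(shown):
            if task not in named:
                problems.append(f"{tier}: printed task not in plan: {task}")
                continue
            for scaffold in sorted(shown[task] - named[task]):
                problems.append(f"{tier}: {task} scaffold not named: {scaffold}")
        for task in sorted(named):
            if task not in printed_anywhere:
                problems.append(f"{tier}: plan names unprinted task: {task}")
                continue
            for scaffold in sorted(named[task] - shown.get(task, set())):
                problems.append(f"{tier}: {task} scaffold not printed: {scaffold}")
    return problems
```

Tracking scaffolds per task is what catches a bare "P1" in the plan when the worksheet prints a tape
diagram with it.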

Shared content is guaranteed by `from_shared` blocks; the check targets document-specific blocks and
plan prose. Also confirm the exact `shared.standard_code` string appears in each of the three tier
documents' `eyebrow` (`"[Grade] [Subject] · [standard_code]"`) — the standard must be named on every
tier, not only in the teacher plan. Fix mismatches before making the documents.
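
The `eyebrow` confirmation can be sketched as below, assuming the three `eyebrow` strings are
collected in a dict keyed by tier. The function names, the tier keys, and the sample grade
and code are illustrative assumptions.

```python
TIERS = ("below", "at", "above")  # hypothetical tier keys


def build_eyebrow(grade: str, subject: str, standard_code: str) -> str:
    """Hypothetical helper: fill in "[Grade] [Subject] · [standard_code]"."""
    return f"{grade} {subject} · {standard_code}"


def tiers_missing_code(eyebrows: dict[str, str], standard_code: str) -> list[str]:
    """Hypothetical helper: tiers whose eyebrow does not end in the exact standard code."""
    return [
        tier
        for tier in TIERS
        # Compare the whole segment after the last separator, not a substring.
        if eyebrows.get(tier, "").rpartition(" · ")[2].strip() != standard_code
    ]


# Illustrative grade and code.
sample = {tier: build_eyebrow("Grade 4", "Mathematics", "4.NF.A.1") for tier in TIERS}
```

Comparing the whole final segment avoids a false pass when one code is a prefix of another.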

## Classroom-ready (every document)

The tiers run on what the teacher already has. Every resource a worksheet or the plan names must be
a printed block in this package, equipment the classroom has, or a sourced resource with its access
path stated (exact title and source, plus a link when you could confirm one). A visual a task
depends on prints on the worksheet that uses it, or the task is rewritten to work from what does
print. Anything harder to get than that stays out unless the teacher steered toward it.
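
One way to sketch that decision, assuming the printed blocks and classroom equipment are known by
name; `Resource`, its fields, and both functions are hypothetical.

```python
from dataclasses import dataclass


@dataclass
class Resource:  # hypothetical record for anything a worksheet or the plan names
    name: str
    title: str = ""
    source: str = ""
    link: str = ""  # optional: filled in only when the link was confirmed
    teacher_steered: bool = False


def is_classroom_ready(resource: Resource, printed: set[str], equipment: set[str]) -> bool:
    """Hypothetical helper: True if the resource may stay in the package."""
    if resource.name in printed or resource.name in equipment:
        return True
    if resource.title and resource.source:  # access path stated
        return True
    return resource.teacher_steered


def tasks_to_rewrite(visuals_needed: dict[str, set[str]], on_worksheet: set[str]) -> list[str]:
    """Hypothetical helper: tasks that need a visual their own worksheet does not print."""
    return sorted(task for task, visuals in visuals_needed.items() if not visuals <= on_worksheet)
```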

## P8 — Flexible grouping (confirm in the teacher plan)

- The `Flexible Grouping` section states the evidence or basis used to assign students to each tier
  (e.g., a specific prior exit ticket, diagnostic score, or "Default profile applied — no diagnostic
  data available"). A blank or generic statement fails.
- The section includes an explicit statement that tier assignments are revisable based on formative
  evidence from THIS lesson (not a standing ability track).

## O4 — Rationale notes (confirm in the teacher plan)

- The `Why this works (1)` and `Why this works (2)` sections are present, and each names a specific
  tier design choice with a stated reason. Generic statements ("scaffolds help learners") fail.
  These sections are required and cannot be dropped to meet page caps; tighten other content
  instead.
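
The presence half of P8 and O4 can be sketched as a single pass over the teacher plan. This assumes
the plan is a dict of section name to text; `plan_section_problems` is hypothetical, and the keyword
list standing in for the "revisable" statement is a guess, not part of the contract.

```python
import re

REQUIRED_SECTIONS = ("Flexible Grouping", "Why this works (1)", "Why this works (2)")
# Assumption: a revisable-assignment statement uses one of these word stems.
REVISABLE = re.compile(r"\b(?:revis|regroup|reassign)\w*", re.IGNORECASE)


def plan_section_problems(sections: dict[str, str]) -> list[str]:
    """Hypothetical helper: report missing sections and a missing revisable statement."""
    problems = [
        f"missing or blank: {name}"
        for name in REQUIRED_SECTIONS
        if not sections.get(name, "").strip()
    ]
    grouping = sections.get("Flexible Grouping", "")
    if grouping.strip() and not REVISABLE.search(grouping):
        problems.append("Flexible Grouping: no revisable-assignment statement found")
    return problems
```

A keyword pass cannot tell a specific statement from a generic one, so that judgment still needs a
read of each section.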

## Student-facing language (ALL tier documents)

Student pages never use instructional-design terminology. Those are teacher words; on a worksheet
they read as labels about the student, not for the student.

- ❌ "CER" — write the organizer labels out: *Claim / Evidence / Reasoning*. ("Write a CER" becomes
  "Explain your claim with evidence and reasoning".)
- ❌ "sensemaking check", "formative check", "misconception", "scaffold", "tier", "differentiation",
  "anchor task" — use student words: *"Check your thinking"*, *"Try this together"*, *"If you finish
  early"*.
- On a student document the tier is named **Group A** (below), **Group B** (at), or **Group C**
  (above): the `title` carries the group letter per the subject template; the `eyebrow` stays
  `"[Grade] [Subject] · [standard_code]"` with no level wording. Grade-level labels are teacher
  words — the teacher plan's tier labels ("Below (Group A)" etc.) carry the association.
- Scaffold prompts get a SHORT student-friendly subheading on its own line (e.g. *"Observe the data
  first"*, *"Check your thinking"*), then the prompt as a normal paragraph below it — never a long
  bold inline label like "**Before Task 2 — sensemaking check:** Complete this sentence…". The
  subheading names what the student does, not the pedagogy behind it.
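
The word and label rules above can be sketched as a scan of one tier document. A minimal sketch,
assuming the `title` spells out the full group name (the subject template decides the real format);
`student_language_problems`, the tier keys, and the level-word list are hypothetical.

```python
import re

GROUP_NAME = {"below": "Group A", "at": "Group B", "above": "Group C"}  # hypothetical tier keys

# Teacher words from the list above; the plural and -ed variants are an assumed extension.
TEACHER_WORDS = re.compile(
    r"\b(cer|sensemaking check|formative check|misconceptions?|scaffold\w*"
    r"|tier(?:s|ed)?|differentiation|anchor task)\b",
    re.IGNORECASE,
)
# Assumption: these phrases approximate "level wording" in an eyebrow.
LEVEL_WORDS = re.compile(r"\b(?:below|above|at grade|on grade|grade[- ]level)\b", re.IGNORECASE)


def student_language_problems(tier: str, title: str, eyebrow: str, body: str) -> list[str]:
    """Hypothetical helper: report teacher words and wrong labels on one student document."""
    found = {word.lower() for word in TEACHER_WORDS.findall(f"{title}\n{eyebrow}\n{body}")}
    problems = [f"teacher word: {word}" for word in sorted(found)]
    if GROUP_NAME[tier] not in title:  # assumption: the title contains the full group name
        problems.append(f"title does not name {GROUP_NAME[tier]}")
    if LEVEL_WORDS.search(eyebrow):
        problems.append("eyebrow contains level wording")
    return problems
```

Word boundaries keep "tier" from matching inside "frontier". A hit can still be subject vocabulary
("differentiation" in a calculus lesson), so treat each one as a prompt to reread.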

## Asset framing (below-tier documents)

Student-facing language must not signal reduced expectations. Scaffolds appear as natural task
design, not announced supports.

- ❌ "Task 1 (Scaffolded) / Task 2 (Guided) / Task 3 (Independent)": a student who sees these labels
  knows they are on the easier version.
- ❌ "Use this if you need it" / "Here is a sentence starter": names the support as a crutch.
- ❌ Any header, label, or aside that distinguishes scaffolded tasks from unscaffolded ones.
- ✓ The organizer, annotation frame, or sentence support simply appears as part of the task layout.
- ✓ Tasks are numbered without scaffold-level labels.
- ✓ Sentence supports at the top of the document are introduced universally ("You can use these
  sentence supports:"), not conditionally ("Use these if you get stuck.").
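
The phrases ruled out above can be caught with a short pattern list. A minimal sketch, assuming the
worksheet text is available line by line; `announced_supports` is hypothetical and covers only the
wordings quoted in this section.

```python
import re

# Assumption: only the wordings quoted in this section are matched, not paraphrases.
ANNOUNCED_SUPPORT = (
    r"\((?:scaffolded|guided|independent)\)",  # scaffold-level label on a task
    r"\bif you (?:need it|get stuck)\b",  # support offered conditionally
    r"\bhere is a sentence starter\b",  # support named as a support
)


def announced_supports(lines: list[str]) -> list[str]:
    """Hypothetical helper: return the worksheet lines that announce a support."""
    return [
        line
        for line in lines
        if any(re.search(pattern, line, re.IGNORECASE) for pattern in ANNOUNCED_SUPPORT)
    ]
```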

## Accessibility (the pages get photocopied)

Meaning lives in the words, never in color, position, or decoration alone: point students to "the
Evidence column," never "the box on the right." Color is welcome, but never as the only carrier of
meaning. Every write-in space is labeled with what goes in it, and anything drawn rather than
written (like a number line) states its task in words.
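
A rough sketch of that check, assuming directions and write-in labels are collected as lists of
strings; `accessibility_problems` and the noun and color lists are hypothetical and deliberately
incomplete.

```python
import re

# Assumption: a small sample of position-only and color-only pointers.
POSITION_OR_COLOR = re.compile(
    r"\bthe (?:box|column|table|space) (?:on the (?:left|right)|above|below)\b"
    r"|\bthe (?:red|blue|green|yellow) (?:box|column|table|space)\b",
    re.IGNORECASE,
)


def accessibility_problems(directions: list[str], write_in_labels: list[str]) -> list[str]:
    """Hypothetical helper: report position/color pointers and unlabeled write-in spaces."""
    problems = [
        f"position or color pointer: {text}"
        for text in directions
        if POSITION_OR_COLOR.search(text)
    ]
    problems += [
        f"write-in space {number} has no label"
        for number, label in enumerate(write_in_labels, start=1)
        if not label.strip()
    ]
    return problems
```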

---

Copyright 2026 Anthropic, PBC · Copyright 2026 Learning Commons · SPDX-License-Identifier: Apache-2.0
