# Science — differentiation pedagogy

Loaded by `k12-lesson-differentiation` when the subject is **science**.

## Identify the source lesson

Detect which scenario applies (B2 is the URL variant of B):

**Scenario A — Source lesson exists in the prior conversation**
If a lesson was produced or discussed earlier in this conversation, use it directly. Do NOT re-ask the teacher to share it.

**Scenario B — Teacher uploads a source lesson**
Read the file first. Confirm the grade level, Performance Expectation (PE), anchoring phenomenon, lesson structure and phases, and which Science and Engineering Practices (SEPs) and Crosscutting Concepts (CCCs) are foregrounded. If the file is unreadable on the first attempt, surface the error clearly and ask the teacher to re-share it. Do NOT silently fabricate a lesson.

**Scenario B2 — Teacher links a source lesson by URL**
Fetch the URL and read its content first. Then confirm grade level, Performance Expectation (PE), anchoring phenomenon, lesson structure and phases, and foregrounded SEP(s)/CCC(s) exactly as in Scenario B. If the fetch fails or returns unusable content, surface the error clearly and ask the teacher to paste the lesson text or upload the file. Do NOT silently fabricate a lesson.

**Fetching the lesson completes Step 1 only — it does NOT replace standards grounding.** Continue to Step 2 — Ground in standards. Skipping Step 2 after a URL fetch is the same critical failure as skipping it for an uploaded lesson.

**Scenario C — No source lesson present**
Ask before proceeding:
> "Happy to differentiate. Do you have a specific lesson in mind? You can paste it, share a file, or tell me the grade + topic + standard and I'll work from that."

**Detect OpenSciEd use.** OpenSciEd is confirmed when either:
1. The teacher explicitly says so: "OpenSciEd," "OSE," "we use OpenSciEd"
2. The uploaded source lesson contains OSE structural markers:
   - Driving Question Board (DQB) references
   - Scientists Circle or consensus model activities
   - "What are we figuring out?" framing in the objective

**The teacher's explicit statement overrides signals from the provided lesson.** If the teacher says "I use
OpenSciEd," treat the lesson as OSE-confirmed regardless of the curriculum branding it carries.
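
The precedence between the two signals can be sketched as a small function. This is a minimal sketch: `ose_confirmed` and its parameters are hypothetical.

```python
from typing import Optional


def ose_confirmed(teacher_says_ose: Optional[bool], lesson_has_markers: bool) -> bool:
    """Hypothetical helper. teacher_says_ose is None when the teacher said nothing."""
    # The teacher's explicit statement wins over the signal from the lesson.
    if teacher_says_ose is not None:
        return teacher_says_ose
    # True when the lesson contains the OSE structural markers listed above.
    return lesson_has_markers
```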

---

## Standards grounding

Follow **Step 2 — Ground in standards** in SKILL.md: if the Learning Commons Knowledge Graph
is connected, use the Science section of `references/learning-commons-kg.md`; if not,
proceed from best knowledge and add the disclaimer footer to the teacher plan.

**State-aware standards:** When the state is known from Step 0, pass the relevant jurisdiction in the KG call.

---

## The differentiation rules

Apply all eight rules to every differentiated lesson.

### R1 — Output structure

**1 integrated teacher-facing lesson plan + 3 pure student-ready worksheets. NEVER 3 separate per-level lesson plans.**

The lesson plan is a single document, organized by lesson phase, that the teacher can use instead of (or alongside) the source lesson. Phases where all students work together (Launch Phenomenon, Sensemaking Discussion, Synthesis) are written once. Phases where students work independently (Investigation, explanation or Claim-Evidence-Reasoning (CER) task) show all three tiers in stacked labeled blocks.

Do not produce 3 documents that each mix teacher notes and student tasks.

### R2 — Three-dimensional scope preservation

**Every tier addresses the original PE. Every SEP, CCC, and DCI element must appear in all tiers — including the hard cases.**

For states other than Texas, all three NGSS dimensions are non-negotiable:
- **SEP**: the same foregrounded practice(s) appear in every tier's task (e.g., if the lesson foregrounds "Constructing Explanations," every tier constructs an explanation)
- **CCC**: the same crosscutting concept lens is applied in every tier
- **DCI**: the same disciplinary core idea is the content target for all tiers

Reducing cognitive scope for below-level students — removing a dimension, replacing investigation with a reading, or simplifying the phenomenon — is not differentiation.
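
Scope preservation amounts to a set comparison: whatever the source lesson foregrounds must also appear in each tier. A minimal sketch, assuming each tier has been tagged with its SEP, CCC, and DCI elements; `missing_dimensions`, the tagging format, and the sample tags are hypothetical.

```python
def missing_dimensions(source: dict, tiers: dict) -> dict:
    """Hypothetical check: map each tier to the source elements it dropped."""
    gaps = {}
    for tier, dims in tiers.items():
        lost = {}
        for dim, required in source.items():
            dropped = required - dims.get(dim, set())  # a missing key drops everything
            if dropped:
                lost[dim] = sorted(dropped)
        if lost:
            gaps[tier] = lost
    return gaps


# Assumption: illustrative tags, not taken from a real lesson.
source = {"SEP": {"Constructing Explanations"}, "CCC": {"Energy and Matter"}, "DCI": {"PS3.B"}}
tiers = {
    "below": {"CCC": {"Energy and Matter"}, "DCI": {"PS3.B"}},  # practice was removed
    "at": source,
    "above": source,
}
print(missing_dimensions(source, tiers))  # {'below': {'SEP': ['Constructing Explanations']}}
```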

**Engagement must be preserved at the Below tier.** Do not hand the Below tier a structured worksheet while the At and Above tiers do open-ended investigations. All tiers investigate the same phenomenon, with different supports, not different tasks.

### R3 — Teach up via the Observation → Representation → Explanation progression

**Below-level scaffolds route students UP to grade-level explanation, not around it. Not "just simpler tasks."**

| Tier | Entry point in the O→R→E progression |
|---|---|
| Below | Observation → Representation (structured, with supports), then into Explanation with scaffolded CER frame |
| At | Representation → Explanation (standard CER) |
| Above | Explanation → Extension (generalization, counter-phenomenon, quantification, engineering application) |

**Below-level scaffolds must:**
- Help students access and make sense of their observations (structured observation prompts, annotated diagrams)
- Provide a scaffold for moving from observation to a data representation (guided data table, partial model template to populate)
- Guide construction of a CER with a sentence support, NOT provide the explanation itself

**The sensemaking conflict is non-negotiable.** Do not smooth over the cognitive conflict between prior conception and observation for below-level students — help them name it: *"I thought ____ but I observed ____. Now I think ____."*

**Identifying the conceptual prerequisite:**
Use the DCI code from the PE. NGSS DCI progressions are explicit — the same core idea appears at K–2, 3–5, 6–8, and 9–12 at increasing sophistication. Identify what conceptual model students at the prior grade band built for this DCI and use that as the below-level scaffold's bridge. Name it in the Three-Dimensional Map as the prerequisite. This is typically a within- or adjacent-grade-band conceptual dependency, not a cascading cross-grade chain.

- ✓ "Below-level uses [prior grade band's model of energy transfer]; students apply that representation to explain the new phenomenon."
- ✗ "Below-level gets an easier version of the investigation."

### R4 — Below-level scaffolds

**The goal is to preserve productive struggle through sensemaking, not eliminate it. Scaffolds support students through the inquiry, not around it. NEVER route below-level students away from the investigation.**

Failure modes to avoid:

- ❌ Pre-telling the explanation before students investigate.
- ❌ Removing investigation for below-level students — giving them a reading or video while other students investigate.
- ❌ Simplifying the phenomenon — all tiers observe the same phenomenon.
- ❌ Keyword strategies: "Look for the word 'heat' — that means energy transfer."
- ❌ Answer-revealing support stations.
- ❌ Literacy-only scaffolding as a substitute for science practice scaffolding.

Acceptable scaffolds:

- ✓ **Guiding/analysis questions** that sequence observation → connection → meaning: *"What changed? What stayed the same? What do you think caused that?"*
- ✓ **Sentence supports for CER**: *"I claim ____. My evidence is ____. This supports my claim because ____."*
- ✓ **Partial model templates** — a structured diagram students populate, not a completed diagram they label.
- ✓ **Vocabulary support** — word banks or brief glossaries at the top of the task (header-level). Include everyday-language definition.
- ✓ **Structured observation sheet** with explicit prompts (*"Draw what you see. Label any changes. Circle anything unexpected."*)
- ✓ **Guided data table** with column headers and units pre-filled — students fill in observations, not the interpretation.
- ✓ **Prior knowledge activation** — *"Remember when we figured out [prior concept]? How might that help explain what you're seeing now?"*

#### Scaffold density cap

**Cap embedded scaffolds at 1–2 per task. DO NOT EXCEED.**

| Type | Counts toward cap? |
|---|:-:|
| Embedded — printed on every problem or task (organizer, sentence support, hint text) | YES |
| Header-level features — vocabulary box, CER frame at top of worksheet | NO |
| Teacher-side tools — support stations available on request, conferring prompts | NO |

Pick a primary scaffold first. Only add a second if it contributes a genuinely different mode. If the second covers the same cognitive ground, drop it.
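
The cap and the "different mode" rule can be checked together for one task. A minimal sketch, assuming each scaffold is tagged with a `type` from the table and a `mode`; both field names, the mode labels, and `density_problems` are hypothetical.

```python
MAX_EMBEDDED = 2  # upper bound of the 1-2 cap


def density_problems(scaffolds: list[dict]) -> list[str]:
    """Hypothetical check of one task's scaffolds against the density cap."""
    # Header-level and teacher-side supports do not count toward the cap.
    modes = [s["mode"] for s in scaffolds if s["type"] == "embedded"]
    problems = []
    if len(modes) > MAX_EMBEDDED:
        problems.append(f"{len(modes)} embedded scaffolds exceed the cap")
    # Assumption: a repeated mode means two scaffolds cover the same cognitive ground.
    if len(set(modes)) < len(modes):
        problems.append("embedded scaffolds share a mode; drop the secondary one")
    return problems


task = [
    {"type": "embedded", "mode": "visual"},    # partial model template
    {"type": "embedded", "mode": "language"},  # sentence support
    {"type": "header", "mode": "language"},    # vocabulary box, not counted
]
print(density_problems(task))  # []
```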

### R5 — Required pedagogical infrastructure

**Every differentiated science lesson must include all five elements, embedded inline in the lesson plan.**

| Element | What it is | Where in lesson plan |
|---|---|---|
| **Formative check** | Concrete mid-lesson or end-of-lesson prompt — exit ticket or CER check. Not "circulate and observe." | Inline in the phase where it occurs |
| **Anchor activity** | A standard-aligned extension for early finishers. Not busywork — must require the foregrounded SEP. Written student-facing in `shared.anchor_activity` and printed on every worksheet — an anchor activity that exists only as a plan description is a failure. | End of lesson plan + all three worksheets |
| **Flexible-grouping language** | Tier assignments tied to THIS lesson's evidence; revisable during the lesson based on the formative check. | Compact callout box in lesson header |
| **Per-level misconception notes** | Common science misconceptions at each level + teacher conferring move + signal for small group. | Inline callout within each tiered activity block — max 2 sentences per level |
| **Sensemaking conflict prompt** | A prompt that explicitly surfaces the tension between prior conception and observation. | Embedded in the Investigation or CER task |

**If OSE-confirmed, three additional elements are non-negotiable across all tiers:**
- **Consensus model** — all tiers contribute to and revise the class consensus model. Below: partial model template. At: blank model. Above: extend the model to account for an additional case.
- **Driving question board** — all tiers add to and reference the DQB.
- **CER structure** — consistent across tiers; only the frame support differs (Below: sentence support. At: prompt only. Above: counter-argument + rebuttal added.)

In addition: **each student worksheet ends with one reflective prompt, present on all three tiers:** *"What are you still wondering about?"* Store it as `shared.reflect_prompt` and name it in each tier's **Worksheet tasks** line in the lesson plan — a printed task the plan never mentions is a failure.

### R6 — Invisible modifications

**Same phenomenon, same investigation, same core explanation task across levels. Only the supports differ.**

All tiers observe the same phenomenon. All tiers investigate with the same materials and procedure. In the integrated lesson plan, the shared investigation and phenomenon appear once under "ALL STUDENTS." The tier blocks show only what differs — scaffolds, conferring prompts, extension.

Do not restate the full investigation text in every tier block — reference it and describe only what differs.

**Do not announce scaffold removals to students.** If a structured observation sheet is used in Task 1 but not Task 3, its absence is silent — no label, aside, or comment (e.g., no "(No template this time)" or "Try it without the frame"). The scaffold simply does not appear; students encounter the task on its own terms.

Numbers, data sets, and material quantities should be identical across tiers by default. They may be adjusted for the Below tier, but only if the investigative structure is fully preserved.

### R7 — Within-level progressive scaffolding

**Each level's worksheet sequences tasks with progressive cognitive demand.**

#### Below-level fade pattern

| Task | Embedded scaffolds | Pattern |
|---|:-:|---|
| Observation task | Up to 2 | Structured |
| Representation task | Up to 1 | Guided |
| CER task | 0–1 embedded (frame at header level OK) | Productive struggle |
| Reflection prompt | 0 | Independent |
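
The fade pattern can be read as a per-task ceiling applied in worksheet order. A minimal sketch: the ceilings come from the table, while `fade_violations` and the task labels are hypothetical.

```python
# Upper bounds on embedded scaffolds, from the fade table.
FADE_LIMITS = {"observation": 2, "representation": 1, "cer": 1, "reflection": 0}


def fade_violations(tasks: list[tuple[str, int]]) -> list[str]:
    """Hypothetical check. tasks holds (task kind, embedded count) in worksheet order."""
    problems = []
    for kind, count in tasks:
        if count > FADE_LIMITS[kind]:
            problems.append(f"{kind}: {count} exceeds limit {FADE_LIMITS[kind]}")
    return problems
```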

#### Above-level extension quality test

Every above-level extension must answer: **what new thinking does this require that the at-level student isn't already doing?**

A real extension requires at least one of:
- **Engineering application**: design a solution using the science concept
- **Counter-phenomenon or anomalous case**: a situation where the phenomenon behaves differently, requiring generalization
- **Quantification**: connect the qualitative explanation to a mathematical relationship (grades 3+)
- **Forward PE preview**: the next NGSS PE in the DCI progression — conceptual element, not just vocabulary
- **Scientific argumentation**: evaluate a competing explanation, find evidence to challenge their own claim, or write a rebuttal
- **Societal/ethical dimension**: how does this phenomenon connect to a real-world problem or decision? (grades 6–12)

Reject if: more of the same investigation, a longer worksheet, or a notation swap only.

### R8 — Scope and defaults

**If tier scope is not specified, ask ONE combined question before generating:**

> "I'll differentiate this into below / at / above grade-level tiers — are those the right three? And any specific learner needs I should know about (ELL levels, IEP goal areas)? If not, I'll apply UDL defaults (sentence supports and vocabulary support across all tiers)."

If scope is already specified, apply defaults silently and proceed.

**Defaults applied silently when not specified:**
- Tiers: below / at / above
- Universal Design for Learning (UDL) features: CER sentence supports and vocabulary glossary in **all three** student worksheets (not Below only; see rubric O5)
- Scope: full lesson (all phases + exit ticket / CER task)
- OSE structure: applied if OSE-confirmed; not applied otherwise
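
The ask-once rule and the silent defaults can be sketched as a merge in which the teacher's request overrides each default. A minimal sketch; `resolve_scope` and its setting names are hypothetical and are not `differentiation.json` fields.

```python
def resolve_scope(request: dict, ose_confirmed: bool) -> tuple[bool, dict]:
    """Hypothetical helper. Returns (ask the combined question?, settings)."""
    defaults = {
        "tiers": ["below", "at", "above"],
        "udl_worksheets": ["below", "at", "above"],  # all three, not Below only
        "scope": "full lesson",
        "ose_structure": ose_confirmed,
    }
    # Assumption: tier scope counts as specified when the request names tiers.
    ask_first = "tiers" not in request
    return ask_first, {**defaults, **request}  # request values override defaults
```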

**When no formative assessment data is available**, default to this below-level profile:
- Has observational access to the phenomenon but cannot yet name the mechanism — perceptual access without explanatory language
- Likely holds at least one common misconception for this DCI; the sensemaking conflict frame (*"I thought ____ but I observed ____"*) is the primary scaffold
- Can produce an observation but needs structure to connect it to a model or CER independently
- The proximate conceptual prerequisite (identified per R3) may not be secure

Design default below-level scaffolding accordingly: structured observation prompts → misconception-surfacing sentence support → CER frame. Do not pre-scaffold the explanation content.

If the inferred gap is wider than one within-band conceptual step, add a flag to the Next Steps block that Tier 2/3 support may be needed beyond lesson-level differentiation.

After generating the default tiered plan, prompt the teacher: *"Do you have any notes from the last lesson (observation notes, CER samples, or exit ticket results) that could tell me which misconception is active, or whether students could access the phenomenon but struggled to explain it?"* The answer can replace the assumed misconception with a confirmed one. It can also show whether students are stuck at the observation→representation step or the representation→explanation step, which shifts where the scaffold focuses. Formative assessment (FA) data rarely inverts the default approach in science, but it meaningfully sharpens it.

---

### Document content — integrated lesson plan (`id: teacher_plan`) — max 5 pages

Organized by phase. Reproduce the source lesson's phase structure (e.g., Launch Phenomenon → Investigation → Sensemaking Discussion → Explanation Task → Synthesis → Exit Ticket). Do not invent phases not present in the source.

The outline below defines the content and order of this document's `sections`: each `##`
heading becomes one section, its body becomes that section's blocks (use `from_shared` blocks
for the PE, misconceptions, and exit ticket; `phase_header` blocks for phases; `labeled` blocks
for the bold fields).

**Length budget: ~2,000 words rendered (the 5-page cap in practice).** Tighten the phase and
tier sections before touching the closers (Why this works, Next Steps) — the most common
overrun is a Worksheet tasks line that restates worksheet content instead of naming it.
**"Why this works (1)" and "Why this works (2)" are required and cannot be dropped to meet the
length budget — cut phase or tier section prose first.**

```markdown
# Differentiated Lesson Plan: [Lesson Title]

**PE:** [verbatim]  **Grade:** [X]  **Duration:** [X min]
**Anchoring Phenomenon:** [one sentence]
*Learner needs: [If no specific needs were provided: "UDL defaults applied — CER sentence supports and vocabulary support across all tiers." If learner needs were specified, describe them here instead.]*

## Learning Objective
[One statement covering all tiers. For OSE-confirmed: "Students will figure out [DCI element] by using [SEP] to make sense of [phenomenon]."]

## Three-Dimensional Map
- **SEP(s):** [name + ≤10-word gist — the PE is already quoted verbatim in the header]
- **CCC(s):** [name + ≤10-word gist]
- **DCI:** [brief]
- **Conceptual prerequisite:** [code + ≤10-word gist] — grounds Below scaffolds
- **Forward PE:** [code + ≤10-word gist] — grounds Above extension

(Density rule applies: the PE appears verbatim exactly once, in the header. Never re-paste
full standard text in this map — code + gist only.)

## Tier Grouping
[One bullet per tier, ≤15 words each: the placement signal for that tier.]
[Then ONE sentence: evidence basis ("Based on prior CER exit ticket on [PE]" or "Default
profile applied — no FA data available").]
*Tier assignments are revisable — revisit after the formative check.*

---

## [Phase Name — whole class]
[Teacher facilitation moves, key questions, what NOT to do. For OSE-confirmed: consensus model update move + DQB reference.]

## [Phase Name — tiered activity]
**ALL STUDENTS:** [shared setup — same phenomenon, same materials; ONE sentence]

[ONE `table` block — never three labeled paragraph stacks. Columns: Below (Group A) / At (Group B) / Above (Group C).
Two rows:
- **Students do** — ≤25 words per cell, fragments not sentences: the task path and the
  scaffolds in play (plus the extension prompt in the Above cell).
- **Worksheet tasks** — ≤40 words per cell, written LAST: read that tier's FINAL worksheet
  document's blocks top-to-bottom and name every printed task in order — investigation/CER
  tasks by name with their printed scaffolds (e.g. "Observation sheet (structured), CER
  paragraph (frame)"), every tier-only add-on or extension sub-part by its printed heading,
  exit ticket, "If you finish early" anchor task, Reflect prompt. List items; don't restate
  their text. Name nothing unprinted — no "on request" supports, no planned organizer the
  worksheet dropped. Never copy another tier's cell.]

[Then ONE `callout` (note style): misconception watch + conferring move — one sentence per
tier that needs one, ≤2 sentences per level. Never bury these inside the table cells or a
paragraph.]

## Formative Check
[Two required elements:
1. **Mid-lesson checkpoint:** A specific check during the investigation or sensemaking phase. Name the trigger or artifact (e.g., "After the observation table is complete, scan three notebooks: if students are describing observations without connecting to the phenomenon, pause and use the CCC prompt before the CER task"). "Circulate and observe" does not pass.
2. **Exit ticket with explicit sort criteria:** State what a student must produce or demonstrate for THIS lesson's PE, e.g.: "Got it — [e.g., writes a CER that names the specific mechanism and cites data from the investigation] / Almost there — [e.g., claim and evidence present but reasoning does not connect to the DCI] / Needs re-teaching — [e.g., cannot state a claim from the data without prompting]." Generic bucket labels without lesson-specific criteria do not pass.]

## Anchor Activity
[`from_shared: anchor_activity` — the same student-facing task printed on every worksheet — plus one teacher-only line: when to deploy it; must require the foregrounded SEP]

## Why this works (1)
[One specific tier design choice + reasoning]

## Why this works (2)
[A second specific tier design choice + reasoning]

## Next Steps
**Got it (exit ticket passes):** [connect to forward standard or upcoming lesson]
**Almost there:** [targeted small-group or conferring move — specific gap to address]
**Needs re-teaching:** [specific reteach strategy or Tier 2/3 flag if gap is persistent]

```
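
The tiered-activity table rules (word limits, every printed task named in order, nothing unprinted) lend themselves to a mechanical check per tier column. A minimal sketch, assuming the **Worksheet tasks** cell is available as a list of items and that each item is the printed heading plus an optional parenthesized scaffold; `cell_problems` and the sample headings are hypothetical.

```python
def cell_problems(students_do: str, named: list[str], printed: list[str]) -> list[str]:
    """Hypothetical check of one tier column against that tier's final worksheet."""
    problems = []
    if len(students_do.split()) > 25:
        problems.append("Students do: over 25 words")
    if len(", ".join(named).split()) > 40:
        problems.append("Worksheet tasks: over 40 words")

    # Assumption: "Observation sheet (structured)" names the heading "Observation sheet".
    titles = [item.split(" (")[0] for item in named]
    missing = [t for t in printed if t not in titles]
    extra = [t for t in titles if t not in printed]
    problems += [f"printed but not named: {t}" for t in missing]
    problems += [f"named but not printed: {t}" for t in extra]
    if not missing and not extra and titles != printed:
        problems.append("tasks are not listed in worksheet order")
    return problems


printed = ["Observation sheet", "Claim / Evidence / Reasoning", "Exit ticket", "If you finish early", "Reflect"]
named = ["Observation sheet (structured)", "Claim / Evidence / Reasoning (frame)", "Exit ticket", "If you finish early"]
print(cell_problems("Observe, record, explain", named, printed))
# ['printed but not named: Reflect']
```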

### Document content — worksheets (`id: worksheet_group_a` / `worksheet_group_b` / `worksheet_group_c`)

No teacher notes, look-fors, or rationale in any worksheet. Vocabulary, CER sentence supports,
the "If you finish early" anchor task, and the reflective prompt are pulled from `shared` so
they are identical across tiers by construction.

On the printed page, never label anything "CER" or "sensemaking" — those are teacher terms
(see `references/output.md`, Student-facing language). Organizer labels read *Claim / Evidence /
Reasoning*; the sensemaking frame is introduced as *"Check your thinking"*.
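
A quick scan of the rendered worksheet text can catch teacher terms, along with the scaffold-removal announcements R6 forbids. A minimal sketch; `student_language_flags` is hypothetical, and the pattern list covers only the examples in this file, so it is not exhaustive.

```python
import re

# Assumption: a starter list built from the examples in this file.
FLAGGED = re.compile(
    r"\bCER\b|sense-?making|no template this time|without the frame",
    re.IGNORECASE,
)


def student_language_flags(worksheet_text: str) -> list[str]:
    """Hypothetical lint: return each flagged phrase found, in order of appearance."""
    return FLAGGED.findall(worksheet_text)


print(student_language_flags("Write your CER. Try it without the frame."))
# ['CER', 'without the frame']
```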

| Level | Worksheet features |
|---|---|
| Below | Same phenomenon and investigation as At. Scaffolds embedded per R4 with fade pattern per R7. Structured observation sheet, partial model template, CER sentence support at header level. |
| At | Source worksheet preserved or lightly reformatted. Standard CER prompt. |
| Above | Same investigation + extension prompt per R7. CER + counter-argument / rebuttal prompt. |

```markdown
# [Group A / Group B / Group C] — [Lesson Title]

**Name:** _________________ **Date:** _________

## Vocabulary
[`from_shared: vocabulary` — the renderer formats the term–meaning pairs itself; never type a pipe-character table into a `text` field]

**You can use these sentence supports:**
- "I claim ____. My evidence is ____. This supports my claim because ____."
- "I thought ____ but I observed ____. Now I think ____."

---

[Tasks pulled ONE AT A TIME, each with its scaffold directly above it — per task N: at most
ONE scaffold block (Below only, "For Task N — ...", per R4/R7 fade), then
`{"type": "from_shared", "key": "tN", "label": "N"}` followed by a workspace block. Investigation/CER task text
identical on all three tiers; never re-typed. Writing space after each task is automatic —
do not add answer boxes for tasks.]
[Tier-only add-ons (e.g. Above "Go further" extension) as their own headed sections]

---

## If you finish early
[`from_shared: anchor_activity` — identical block on all three tiers]

## Reflect
[`from_shared: reflect_prompt` — "What are you still wondering about?"]
```
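
The per-task ordering in the template (optional Below scaffold, then the shared task, then its workspace) can be sketched as a loop. The `from_shared` block shape comes from the template, and the `workspace` block has no `size`, so it takes the grade-banded default; `task_blocks` is the example's own helper, and each scaffold block is passed in already built.

```python
def task_blocks(n_tasks: int, tier: str, scaffolds: dict[int, dict]) -> list[dict]:
    """Hypothetical builder. scaffolds maps a task number to one scaffold block."""
    blocks = []
    for n in range(1, n_tasks + 1):
        # At most one scaffold block per task, Below only, directly above the task.
        if tier == "below" and n in scaffolds:
            blocks.append(scaffolds[n])
        # Task text is pulled from shared, never re-typed.
        blocks.append({"type": "from_shared", "key": f"t{n}", "label": str(n)})
        blocks.append({"type": "workspace"})  # no size: grade-banded default
    return blocks


task_1_scaffold = ...  # placeholder for the "For Task 1 — ..." scaffold block
scaffolds = {1: task_1_scaffold}
below = task_blocks(2, "below", scaffolds)
at = task_blocks(2, "at", scaffolds)
```

A task with no entry in `scaffolds` gets no extra block, so the fade stays silent as R6 requires.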

---

## Writing differentiation.json — science mapping

*Every path writes these fields into `differentiation.json` (5a). Beyond that, this mapping decides
content and which page carries it, never layout.*

- `shared.subject`: `"Science"`
- `shared.standard_code` / `shared.standard_text`: the Performance Expectation, verbatim
- `shared.anchor_task`: the anchoring phenomenon
- `shared.t1`..`tN`: the investigation and CER tasks shared by ALL tiers, one task per key, faceted as `{teacher: "the difficulty and what to watch for, as a plain sentence", student: <the task>}`
- `shared.sentence_frames`: CER frames as plain text with blanks sized for handwriting, placed with the task's writing space
- Teacher document: **integrated differentiated lesson plan** (organized by phase), max 5 pages; worksheets max 2 pages each
- **Copyright:** do NOT reproduce OpenSciEd (OSE) student-facing text verbatim — this applies to investigation instructions, phenomenon descriptions, and CER prompts drawn from OSE materials.
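
A minimal sketch of the `shared` object under this mapping, with `anchor_activity` and `reflect_prompt` from R5 included. The key names come from this file and `references/differentiation-json.md`; the cold-glass lesson content is hypothetical, and the grade and PE fields are left as placeholders.

```python
import json

shared = {
    "subject": "Science",
    "grade": "<grade>",                      # placeholder
    "standard_code": "<PE code>",            # placeholder: fill from Step 2
    "standard_text": "<PE text, verbatim>",  # placeholder: never paraphrase
    # Hypothetical lesson content from here through t1.
    "anchor_task": "Droplets appear on the outside of a cold glass.",
    "t1": {
        "teacher": "Students may say the glass leaks; watch for claims with no observation behind them.",
        "student": "Observe the glass for five minutes and record what changes.",
    },
    # Frames are stored as plain text.
    "sentence_frames": (
        "I claim ____. My evidence is ____. This supports my claim because ____.\n"
        "I thought ____ but I observed ____. Now I think ____."
    ),
    "anchor_activity": "Predict what happens with a warm glass and explain why.",  # hypothetical
    "reflect_prompt": "What are you still wondering about?",
}

text = json.dumps({"shared": shared}, indent=2)
print(text)
```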

---

Copyright 2026 Anthropic, PBC · Copyright 2026 Learning Commons · SPDX-License-Identifier: Apache-2.0
