# Social Studies — differentiation pedagogy

Loaded by `k12-lesson-differentiation` when the subject is **social studies**.

## Identify the source lesson

**State identification.** Social studies standards are state-specific. If the teacher names a state (or one is established earlier in the conversation), anchor to it: use the state-specific standards framework (e.g., California HSS Framework, Texas TEKS, New York Passport to Social Studies) as the primary content scope reference. If the teacher does not name a state and it is not inferrable, ask.

**C3 Framework note.** The C3 Framework is an *inquiry design* framework, not a standards document. Use C3 for instructional design principles (inquiry arc, sourcing, argumentation, civic action) but defer to state standards for what students must know and be able to do. If the teacher references C3 directly, use its inquiry arc to structure the lesson's tasks — but anchor content scope to the state standard.

Then detect which scenario applies:

**Scenario A — Source lesson exists in the prior conversation**
If a lesson was produced or discussed earlier in this conversation, use it directly. Do NOT re-ask the teacher to share it.


**Scenario B — Teacher uploads a source lesson**
Read the file first. Confirm: grade level, subject (history / civics / geography / economics),
standard, learning objective, lesson structure. **Also extract the state** from the standard
code if present (TEKS 113.xx → Texas; California HSS/CCSS → California; MA Curriculum
Framework → Massachusetts; etc.). Store as state — do not ask the teacher if it can be
inferred from the standard code.
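
A minimal sketch of that inference, assuming the standard arrives as a plain string. The function name and regular expressions are hypothetical and cover only the three states named above; a `None` result means the state still has to be asked for.

```python
import re
from typing import Optional

# Hypothetical patterns, limited to the three example states.
STATE_PATTERNS = [
    (re.compile(r"\bTEKS\b"), "Texas"),
    (re.compile(r"\b(California|CA)[ /-](HSS|CCSS)\b"), "California"),
    (re.compile(r"\bMA Curriculum Framework\b"), "Massachusetts"),
]


def infer_state(standard: str) -> Optional[str]:
    """Return the state when exactly one pattern matches, else None."""
    matches = {state for pattern, state in STATE_PATTERNS if pattern.search(standard)}
    # Zero matches or conflicting matches: do not guess.
    return matches.pop() if len(matches) == 1 else None
```

Returning `None` on conflicting matches is a deliberate choice: a wrong state would misanchor the content scope of every tier.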


**Scenario B2 — Teacher links a source lesson by URL**
Fetch the URL and read its content first. Then confirm grade level, subject (history / civics / geography / economics), standard, learning objective, and lesson structure exactly as in Scenario B. If the fetch fails or returns unusable content, surface the error clearly and ask the teacher to paste the lesson text or upload the file. Do NOT silently fabricate a lesson.

**Fetching the lesson completes Step 1 only — it does NOT replace standards grounding.** Continue to Step 2 — Ground in standards. Skipping Step 2 after a URL fetch is the same critical failure as skipping it for an uploaded lesson.

**Scenario C — No source lesson present**
Ask before proceeding (include state if state is also unknown):
> "Happy to differentiate. Do you have a specific lesson in mind? You can paste it, share a file, or tell me the grade + topic + standard and I'll work from that."
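
The four scenarios can be sketched as one routing function. The name `route_source`, its arguments, and the action strings are hypothetical.

```python
def route_source(source=None, fetch_ok=False):
    """Return (scenario, next action). Hypothetical helper."""
    # source is one of "upload", "url", "prior_lesson", or None.
    if source == "upload":
        return "B", "read file, confirm details, go to Step 2"
    if source == "url":
        if fetch_ok:
            # A successful fetch completes Step 1 only.
            return "B2", "confirm details, go to Step 2"
        # Never fabricate a lesson after a failed fetch.
        return "B2", "report error, ask for paste or upload"
    if source == "prior_lesson":
        return "A", "use lesson, go to Step 2"
    return "C", "ask for a lesson"
```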

---

## Standards grounding

Follow **Step 2 — Ground in standards** in SKILL.md: if the Learning Commons Knowledge Graph
is connected, use the Social Studies section of `references/learning-commons-kg.md`; if not,
proceed from best knowledge and add the disclaimer footer to the teacher plan.

## The differentiation rules

Apply all eight rules to every differentiated lesson.

### R1 — Output structure

**1 cohesive teacher-facing differentiation plan + 3 pure student-ready worksheets. NEVER 3 hybrid per-level lesson plans.**

The hybrid pattern — 3 per-level documents each mixing teacher notes and student content — is a specific failure mode. The teacher plan covers all levels in one document; the worksheets are student-only.

### R2 — Standard scope preservation

**Every level addresses the original standard. Every standard element stays in play across all levels — including the hard cases.**

The standard's hardest cognitive demand is exactly what below-level students most need to encounter with scaffolds, not the element to drop. Common failure modes:
- ❌ Replacing a corroboration task (compare two sources) with a single-source task for below-level students — not differentiation, just a different assignment.
- ❌ Removing the essential question from below-level work.
- ❌ Replacing argumentation with identification for below-level students.

**Engagement must be preserved at the Below tier.** Do not assign rich primary sources or compelling essential questions to At/Above and worksheet drills to Below. All tiers engage the same essential question and source context — with different supports, not different tasks.

### R3 — Teach-up via prerequisites

**Below-level scaffolds route students UP to grade-level work, grounded in the two default social studies (SS) prerequisites. Not "just easier."**

- ✓ "Below-level uses a guided annotation frame (SOAPS) scaffolding the sourcing routine; students apply it to the same grade-level source task."
- ✗ "Below-level uses a shorter text / simpler vocabulary / fewer sources."

**The two SS prerequisites.** The Knowledge Graph (KG) provides explicit prerequisite mappings for math but not for social studies standards. Use these two stable defaults, which apply to nearly every SS lesson:

1. **Content vocabulary.** The specific terms needed to access the lesson's sources and tasks are the primary gate. Extract the 4–6 key terms from the lesson's own source material; these become the word bank. Vocabulary is a prerequisite gate, not just a Universal Design for Learning (UDL) feature, so it belongs here even though R8 also requires it as a UDL default across all tiers.

2. **Sourcing as a taught routine.** Sourcing (who produced this, why, and under what conditions?) is the foundational disciplinary skill — the prerequisite for contextualization and corroboration. Treat it as a *taught routine*, not an assumed capacity. Disciplinary thinking skills do not follow a strict grade-level progression; the question is whether the routine has been explicitly taught, not which grade introduced it. Default to a guided annotation frame (SOAPS or HAPP) as the primary below-level scaffold unless the teacher confirms sourcing is established practice in the class.

When the teacher confirms sourcing is established, shift the below-level scaffold toward contextualization support. When the lesson targets corroboration, treat sourcing + contextualization as the prerequisite baseline and scaffold from there.
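
A minimal sketch of how the two prerequisites combine into a below-level plan. The function, its keys, and its labels are hypothetical.

```python
def below_level_focus(terms, case="default"):
    """Return the word bank and skills to scaffold. Hypothetical helper."""
    # Prerequisite 1: the word bank holds 4 to 6 terms from the lesson's sources.
    if not 4 <= len(terms) <= 6:
        raise ValueError("word bank needs 4 to 6 terms")

    # Prerequisite 2: choose the skill focus.
    if case == "targets_corroboration":
        skills = ["sourcing", "contextualization"]
    elif case == "sourcing_established":
        skills = ["contextualization"]
    else:
        skills = ["sourcing"]  # default: guided annotation frame (SOAPS or HAPP)
    return {"word_bank": list(terms), "skills": skills}
```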

#### Source complexity entry point

| Tier | Entry point |
|---|---|
| Below | Concrete / Visual — photograph, map, artifact, or heavily annotated short excerpt; 1 source; scaffolded analysis frame |
| At | Representational / Textual — leveled text or lightly annotated primary source; 1–2 sources; structured questions |
| Above | Abstract / Argumentative — full primary source(s) or complex secondary text; 2–3 sources; open synthesis or argument task |

### R4 — Below-level scaffolds

**The goal is to preserve productive struggle, not eliminate it — scaffolds support thinking without revealing answers or collapsing the historical/civic reasoning the standard requires.**

Failure modes to avoid:

- ❌ Single-cause simplification: reducing complex historical causation to one factor for below-level students. Oversimplification is not a scaffold — it undermines the disciplinary thinking the standard requires.
- ❌ Answer-embedded questions: framing questions so the historical interpretation is revealed in the question itself.
- ❌ Fill-in-the-blank narratives where students only insert pre-given facts.
- ❌ Presentism framing: simplifying the past by judging it through modern values instead of scaffolding its historical context.
- ❌ Multiple-choice sourcing when the standard requires open analysis or argument.

Acceptable scaffolds:

- ✓ Sentence supports for historical/civic analysis: "This source shows ___ because ___. This matters because ___."
- ✓ Guided annotation frames (e.g., SOAPS: Source, Occasion, Audience, Purpose, Subject; or HAPP: Historical context, Audience, Purpose, Point of view) — pre-structured with prompts, not pre-filled answers.
- ✓ Tiered texts: same topic and essential question, different reading complexity. Same questions across all tiers.
- ✓ Visual primary sources (photographs, maps, political cartoons) as concrete entry points before transitioning to text-based sources.
- ✓ Word banks for discipline-specific vocabulary (not for choosing the argument or answer). Note: word banks appear on all tiers by default per R8 UDL — do not restrict them to Below only.
- ✓ Graphic organizers matched to the thinking type (see table below).
- ✓ Reduced source set with an explicit transfer step: "Analyze this one source first, then apply the same thinking to the second source."

#### Concept → primary scaffold

| Social studies thinking type | Primary scaffold |
|---|---|
| Chronological reasoning / sequence | Annotated timeline or cause-effect chain organizer |
| Primary source analysis | Guided annotation frame (SOAPS or HAPP) |
| Geographic / spatial reasoning | Labeled map with structured guiding questions |
| Civic argument / claim-based reasoning | CER (Claim-Evidence-Reasoning) frame |
| Economic decision-making / trade-offs | Cost-benefit or scarcity organizer |
| Multiple perspectives / point of view | Two-column perspective organizer |
| Comparative / synthesis | T-chart or evidence synthesis matrix |

Pick the **primary scaffold** based on the disciplinary thinking type, not the grade level. If the thinking type spans categories, pick the scaffold for the harder lift for below-level students.
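
The table and the tie-break rule can be sketched as a lookup. The short keys and the function name are hypothetical, and the sketch assumes the caller has already ranked the thinking types from hardest to easiest for below-level students, which remains a judgment call.

```python
# Hypothetical short keys for the rows of the table.
PRIMARY_SCAFFOLD = {
    "chronology": "Annotated timeline or cause-effect chain organizer",
    "source_analysis": "Guided annotation frame (SOAPS or HAPP)",
    "geography": "Labeled map with structured guiding questions",
    "civic_argument": "CER (Claim-Evidence-Reasoning) frame",
    "economics": "Cost-benefit or scarcity organizer",
    "perspectives": "Two-column perspective organizer",
    "synthesis": "T-chart or evidence synthesis matrix",
}


def primary_scaffold(types_hardest_first):
    """Return one scaffold. Grade level is intentionally not an input."""
    # Assumption: index 0 is the harder lift for below-level students.
    return PRIMARY_SCAFFOLD[types_hardest_first[0]]
```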

The test: does the scaffold leave the disciplinary thinking to the student, or does it perform that thinking for the student? If the latter, it is not a scaffold.

#### Scaffold density cap

**Cap embedded scaffolds at 1–2 per task. DO NOT EXCEED.**

| Type | Counts toward cap? |
|---|:-:|
| Embedded — printed directly on the task (organizer, sentence support, annotation prompt) | YES |
| Header-level features — vocabulary box, sentence supports at top of worksheet | NO |
| Teacher-side tools — tiered texts available on request, conferring prompts | NO |

**Pick a primary scaffold first.** Only add a second if it contributes a genuinely different mode. If the second asks the student to do the same cognitive work, drop it.
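
A minimal sketch of the cap check for a single task, assuming each scaffold is tagged with a placement and a mode. The `placement` and `mode` fields and their values are hypothetical labels, not part of the document schema.

```python
MAX_EMBEDDED = 2


def within_cap(scaffolds):
    """Check one task's scaffolds. Field names are hypothetical."""
    # Header-level features and teacher-side tools do not count toward the cap.
    embedded = [s for s in scaffolds if s["placement"] == "embedded"]
    if len(embedded) > MAX_EMBEDDED:
        return False
    # A second embedded scaffold must contribute a different mode.
    modes = {s["mode"] for s in embedded}
    return len(modes) == len(embedded)
```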

### R5 — Required pedagogical infrastructure

**Every differentiated lesson must include all four:**

| Section | What it is | Where |
|---|---|---|
| **Formative check** | Concrete mid-lesson or end-of-lesson prompt to gauge readiness — a tiered exit ticket counts. Not "monitor students." | Teacher plan + per-level worksheet |
| **Anchor activity** | Standard-aligned task for early finishers — e.g., an additional source to analyze, a "so what?" extension question, or a connection to a current event. Not busywork. Written student-facing in `shared.anchor_activity` and printed on every worksheet — an anchor activity that exists only as a plan description is a failure. | Teacher plan + all three worksheets |
| **Flexible-grouping language** | Tier assignments tied to THIS lesson's evidence, explicitly revisable based on what the formative check reveals. Not static ability tracks. | Teacher plan |
| **Per-level misconception notes** | Common disciplinary errors specific to each level + teacher prompt + signal for pulling a small group. KG-sourced when available, drafted otherwise. | Teacher plan |

In addition: **each student worksheet ends with one open-ended or reflective prompt, present on all three tiers** — e.g., "What questions does this source raise for you?", "Whose perspective is missing from these sources?", "How does this connect to something happening today?" This is not optional for any tier. Store it as `shared.reflect_prompt` and name it in each tier's **Worksheet tasks** line in the teacher plan — a printed task the plan never mentions is a failure.
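
The worksheet side of R5 can be checked mechanically. This sketch assumes each worksheet has been flattened to a list of blocks; the `from_shared` block shape and the two keys come from this file, while the function name and return format are hypothetical.

```python
# Keys that every worksheet must print from `shared`.
REQUIRED_KEYS = ("anchor_activity", "reflect_prompt")


def missing_shared_blocks(worksheets):
    """Map worksheet id -> required keys it fails to print. Hypothetical helper."""
    missing = {}
    # Assumption: `worksheets` maps an id to a flat list of block dicts.
    for ws_id, blocks in worksheets.items():
        printed = {b["key"] for b in blocks if b.get("type") == "from_shared"}
        absent = [key for key in REQUIRED_KEYS if key not in printed]
        if absent:
            missing[ws_id] = absent
    return missing
```

An empty result only shows the blocks are printed; whether the anchor activity is standard-aligned still needs a read.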

### R6 — Invisible modifications

**Same essential question / same source context / same core task across levels where pedagogically possible. Only the supports differ.**

What can differ: reading complexity of the text provided; scaffolds on the worksheet; optional teacher-provided supports during conferring; the extension or reflection prompt.

What should NOT differ: the essential question being investigated; the type of disciplinary thinking required (do not downgrade the thinking type for below-level); the historical/geographic/civic phenomenon under study.

**Do not announce scaffold removals to students.** If a scaffold appears in Task 1 but not Task 3, its absence is silent — no label, aside, or comment (e.g., no "(No annotation frame this time)" or "Try it without the organizer"). The scaffold simply does not appear; students encounter the task on its own terms.

Use the same primary source(s) across tiers by default. Source complexity may be adjusted for Below (e.g., an annotated excerpt vs. the full document) only if the core analytical task is fully preserved.
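
A rough lint for two R6 requirements: an identical shared-task sequence on every tier, and no announced scaffold removals. It assumes each worksheet is a flat list of blocks; the function names are hypothetical, and the phrase pattern is a heuristic built from the two examples above, so it can both miss and over-flag.

```python
import re

# Heuristic (assumption): phrasing modeled on the two example announcements.
ANNOUNCEMENT = re.compile(r"\bno\b.*\bthis time\b|\bwithout the\b", re.IGNORECASE)


def task_keys(blocks):
    """Return shared task keys (t1, t2, ...) in printed order."""
    return tuple(
        b["key"] for b in blocks
        if b.get("type") == "from_shared" and re.fullmatch(r"t\d+", b["key"])
    )


def r6_problems(worksheets):
    """List possible R6 violations. Hypothetical helper."""
    problems = []
    # More than one distinct sequence means the core task differs by tier.
    if len({task_keys(blocks) for blocks in worksheets.values()}) > 1:
        problems.append("shared task sequence differs across tiers")
    for ws_id, blocks in worksheets.items():
        if any(ANNOUNCEMENT.search(b.get("text", "")) for b in blocks):
            problems.append(f"{ws_id}: possible scaffold-removal announcement")
    return problems
```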

### R7 — Within-level progressive scaffolding

**Each level's worksheet sequences tasks with progressive cognitive demand.**

#### Below-level fade pattern

| Task | Embedded scaffolds | Pattern |
|---|:-:|---|
| Task 1 | Up to 2 | Scaffolded |
| Task 2 | Up to 1 | Guided |
| Task 3+ | 0 embedded | Independent |
| Exit ticket | 0–1 | Mastery check |

The goal is a true fade (2 → 1 → 0), not cosmetic variation across uniformly-dense tasks.
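
A minimal sketch of a fade check, assuming embedded scaffolds have already been counted per task. The limits come from the table; the function name is hypothetical, and reading "true fade" as "never increases and ends lower than it starts" is an interpretation.

```python
def is_true_fade(task_counts, exit_ticket_count):
    """Check Below-level scaffold counts, Task 1 first. Hypothetical helper."""
    # Per-task limits: Task 1 -> 2, Task 2 -> 1, Task 3 and later -> 0.
    within_limits = all(
        count <= max(0, 3 - n) for n, count in enumerate(task_counts, start=1)
    )
    # Interpretation: support never rises from one task to the next...
    never_rises = all(a >= b for a, b in zip(task_counts, task_counts[1:]))
    # ...and actually drops when there is more than one task.
    drops = len(task_counts) < 2 or task_counts[0] > task_counts[-1]
    return within_limits and never_rises and drops and exit_ticket_count <= 1
```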

#### Above-level extension quality test

Every above-level extension must answer: **what new disciplinary thinking does this require that the at-level student isn't already doing?**

A real extension requires at least one of:

| Type | What it requires |
|---|---|
| New cognitive operation | The at-level student sources or describes; the above-level student corroborates, evaluates, or constructs an argument. (Bloom / Webb DOK shift.) |
| Historiographic or disciplinary insight | Surfaces a scholarly debate, interpretive tension, or methodological question — not just "what happened" but "how do we know." |
| Forward-standard preview | A real analytical demand from the forward-progression standard — not just its vocabulary. |
| Open generative task | Student produces something new: historical argument, counterargument, civic proposal, map with a claim. |

Reject if: more sources covering the same argument, notation or vocabulary swap only, or restatement.

### R8 — Scope and defaults

**If tier scope is not specified, ask ONE combined question before generating:**

> "I'll differentiate this into below / at / above grade-level tiers — are those the right three? And any specific learner needs I should know about (ELL students, IEP accommodations, reading levels)? If not, I'll apply UDL defaults (sentence stems and vocabulary support across all tiers)."

If scope is already specified, apply defaults silently and proceed.

**Defaults applied silently when not specified:**
- Tiers: below / at / above
- UDL features: sentence stems and vocabulary glossary in **all three** student worksheets (not Below only — rubric O5)
- Scope: full lesson (all phases + exit ticket)
- Number of levels: 3
- **Tier profiles when no formative assessment (FA) data is available.** Below: content vocabulary gaps likely; sourcing routine not yet internalized; scaffold with guided annotation frame + word bank. At: core vocabulary mostly in place; applies sourcing and contextualization with prompting. Above: handles grade-level text independently; applies sourcing and contextualization with some independence; ready for corroboration or multi-source tasks.
- **FA follow-up prompt.** After generating the default tiered plan, ask: *"Do you have any recent signals about where students are — a vocabulary check, a prior sourcing task, or exit ticket results?"* Social studies FA data mainly helps confirm which of the two default barriers (vocabulary vs. sourcing routine) to weight more heavily — it rarely changes the scaffold type entirely. Treat this as a useful refinement, not a required input.
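
The ask-once-then-default flow can be sketched as a merge. The setting names, the `asked` flag, and the function are hypothetical, and the sketch assumes defaults apply once the combined question has been asked and left unanswered.

```python
# Hypothetical keys holding the default values listed above.
DEFAULTS = {
    "tiers": ("below", "at", "above"),
    "udl_all_tiers": ("sentence stems", "vocabulary glossary"),
    "scope": "full lesson",
}


def resolve_scope(request, asked=False):
    """Return merged settings, or None when the combined question is due."""
    if "tiers" not in request and not asked:
        return None  # ask ONE combined question before generating
    # Teacher-specified values override defaults; the rest fill in silently.
    return {**DEFAULTS, **request}
```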

---

### Document content — teacher plan (`id: teacher_plan`) — max 3 pages

**Length budget: ~1,200 words rendered (the 3-page cap in practice).** Tighten the tier
sections and overview before touching the closers (Flexible Grouping, Why this works, Next
Steps) — the most common overrun is a Worksheet tasks line that restates worksheet content
instead of naming it. **"Why this works (1)" and "Why this works (2)" are required and cannot
be dropped to meet the length budget — cut tier section prose first.**
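
A minimal sketch of the budget check, assuming the plan is available as a mapping from section heading to rendered text and that whitespace-separated tokens approximate words. The function and report keys are hypothetical.

```python
WORD_BUDGET = 1200  # approximate; the 3-page cap is the real limit
REQUIRED = ("Why this works (1)", "Why this works (2)")
TRIM_FIRST = ("Tier Design", "Differentiation Overview")


def budget_report(sections):
    """Summarize overrun and missing required sections. Hypothetical helper."""
    # Assumption: split() on whitespace is close enough to a word count.
    words = sum(len(text.split()) for text in sections.values())
    over = max(0, words - WORD_BUDGET)
    return {
        "over_by": over,
        "missing": [name for name in REQUIRED if name not in sections],
        # Point at tier and overview prose, never at the closers.
        "trim_first": [n for n in TRIM_FIRST if n in sections] if over else [],
    }
```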

The outline below defines the content and order of the teacher plan document's `sections`:
each `##` heading becomes one section, its body becomes that section's blocks (use
`from_shared` blocks for the standard, misconceptions, and exit ticket; `labeled` blocks for
the bold fields).

```markdown
# Differentiation Plan: [Lesson Title]

**Standard:** [verbatim]  **Grade:** [X]  **State:** [X]  **Duration:** [X min]  **Discipline:** [history / civics / geography / economics]
*Learner needs: [If no specific needs were provided: "UDL defaults applied — sentence supports and vocabulary support across all tiers." If learner needs were specified, describe them here instead.]*

## Learning Objective
[Same objective across all tiers — preserved from source lesson]

## Differentiation Overview
[1 short paragraph, ≤3 sentences: approach, source complexity entry point, primary scaffold
type, essential question preserved across tiers. Standards by code + ≤10-word gist — the
target standard is already verbatim in the header.]

## Tier Design
[ONE `table` block — never three labeled paragraph stacks. Columns: Below (Group A) / At (Group B) / Above (Group C).
Rows (a cell may be "—" where a field doesn't apply to that tier):
- **Entry point / grounding** — Below: the 4–6 key vocabulary terms addressed + sourcing
  routine status (scaffolded via [annotation frame type] or established). Above: forward
  standard by code + ≤10-word gist from [state] vertical alignment. At: "—".
- **Scaffolds / extension** — fragments, ≤25 words per cell: Below scaffolds in play; At
  supports; Above extension + which R7 quality type it meets.
- **Conferring move** — one specific prompt per tier.
- **Worksheet tasks** — ≤40 words per cell, written LAST: read that tier's FINAL worksheet
  document's blocks top-to-bottom and name every printed task in order — tasks by name with
  their printed scaffolds (e.g. "Source A read (annotation guide), Sourcing organizer, Claim
  paragraph"), every tier-only add-on or extension sub-part by its printed heading, exit
  ticket, "If you finish early" anchor task, Reflect prompt. List items; don't restate their
  text. Name nothing unprinted — no "on request" supports, no planned organizer the
  worksheet dropped. Never copy another tier's cell.]

[Then ONE `callout` (note style): misconception watch — pattern + teacher prompt, ≤2
sentences per tier that needs one.]

## Formative Check
[Two required elements:
1. **Mid-lesson checkpoint:** A specific check during sourcing or analysis work — name the trigger or artifact (e.g., "After students complete the sourcing organizer, collect and scan: if fewer than half identified the author's purpose, pause and model the HAPP frame with a think-aloud before the claim paragraph"). 'Circulate and observe' does not pass.
2. **Exit ticket with explicit sort criteria:** State what a student must produce or demonstrate for THIS lesson's standard, e.g.: "Got it — [e.g., states a claim and cites two sources with sourcing reasoning] / Almost there — [e.g., states a claim and cites evidence but sourcing reasoning is missing or generic] / Needs re-teaching — [e.g., cannot state a claim independently or cites without attribution]." Generic bucket labels without lesson-specific criteria do not pass.]

## Anchor Activity
[`from_shared: anchor_activity` — the same student-facing task printed on every worksheet — plus one teacher-only line: when to deploy it and why it requires disciplinary reasoning]

## Flexible Grouping
[Current tier assignments, the evidence or basis for placement (e.g., "Placed based on prior sourcing task / exit ticket on [standard]" or "Default profile applied — no diagnostic data available"), and an explicit statement that groups are revisable after the formative check]

## Why this works (1)
[One specific tier design choice + reasoning]

## Why this works (2)
[A second specific tier design choice + reasoning]

## Next Steps
**Got it (exit ticket passes):** [connect to forward standard or upcoming lesson]
**Almost there:** [targeted small-group or conferring move — specific gap to address]
**Needs re-teaching:** [specific reteach strategy or Tier 2/3 flag if gap is persistent]

```
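
The **Worksheet tasks** cell can be sketched as a function of what the final worksheet prints, which keeps unprinted supports out by construction. The function name and the `(name, scaffold)` input pairs are hypothetical; the 40-word cap comes from the outline.

```python
MAX_CELL_WORDS = 40


def worksheet_tasks_cell(printed):
    """Name each printed task in order. Hypothetical helper.

    Assumption: `printed` lists (name, scaffold or None) pairs read
    top-to-bottom from one tier's final worksheet.
    """
    parts = [f"{name} ({scaffold})" if scaffold else name for name, scaffold in printed]
    cell = ", ".join(parts)
    if len(cell.split()) > MAX_CELL_WORDS:
        raise ValueError("cell exceeds 40 words; name tasks, do not restate them")
    return cell
```

Call it once per tier with that tier's own worksheet so no cell is copied from another.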

### Document content — worksheets (`id: worksheet_group_a` / `worksheet_group_b` / `worksheet_group_c`)

No teacher notes, look-fors, or rationale in any worksheet. All three include: vocabulary
glossary + sentence stems + the "If you finish early" anchor task + open-ended reflective
prompt (rubric O5 — UDL across all tiers) — all pulled from `shared` so they are identical
across tiers by construction.

```markdown
# [Group A / Group B / Group C] — [Lesson Title]

**Name:** _________________ **Date:** _________

## Vocabulary
[`from_shared: vocabulary` — the renderer formats the term–meaning pairs itself; never type a pipe-character table into a `text` field]

**You can use these sentence supports:**
- "This source shows ___ because ___. This matters because ___."
- "My strategy was ______ because ______."

---

[Tasks pulled ONE AT A TIME, each with its scaffold directly above it — per task N: at most
ONE scaffold block (Below only, "For Task N — ...", per R4/R7 fade), then
`{"type": "from_shared", "key": "tN", "label": "N"}` followed by a workspace block. Source-analysis task text
identical on all three tiers; never re-typed. Writing space after each task is automatic —
do not add answer boxes for tasks.]
[Tier-only add-ons (e.g. Above "Go further" extension) as their own headed sections]

---

## If you finish early
[`from_shared: anchor_activity` — identical block on all three tiers]

## Reflect
[`from_shared: reflect_prompt` — identical question on all three tiers]
```
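
A minimal sketch of the per-task block order. The `from_shared` block matches the template; the scaffold and workspace blocks are passed in by the caller, and the function name is hypothetical.

```python
def task_blocks(n_tasks, workspace_block, scaffolds=None):
    """Build task blocks in print order. Hypothetical helper.

    `scaffolds` maps a task number to one scaffold block (Below tier only).
    """
    scaffolds = scaffolds or {}
    blocks = []
    for n in range(1, n_tasks + 1):
        if n in scaffolds:
            # At most one block, directly above its task.
            blocks.append(scaffolds[n])
        # Task text is pulled from `shared`, never re-typed.
        blocks.append({"type": "from_shared", "key": f"t{n}", "label": str(n)})
        blocks.append(workspace_block)
    return blocks
```

A task with no entry in `scaffolds` gets no block and no comment, which keeps the fade silent per R6.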

---

## Writing differentiation.json — social studies mapping

*Every path writes this mapping into `differentiation.json` (5a). The mapping decides content
and which page carries it, never layout.*

- `shared.subject`: `"Social Studies"`
- `shared.standard_code` / `shared.standard_text`: the C3 or state standard, verbatim
- `shared.anchor_task`: the essential/compelling question
- `shared.t1`..`tN`: the source analysis tasks shared by ALL tiers, one task per key — faceted {teacher: "the difficulty and what to watch for, as a plain sentence", student: <the task>}
- Teacher document: differentiation plan, max 3 pages; worksheets max 2 pages each
- **Copyright:** do NOT reproduce primary source text or curriculum source-set descriptions verbatim — provide citations and pointers only; student-facing analysis tasks must be original.
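
A minimal sketch of assembling the `shared` fields listed above. The key names follow the mapping; the builder function is hypothetical, the bracketed values are placeholders, and other `shared` keys used by the worksheets (`vocabulary`, `anchor_activity`, `reflect_prompt`) are left out for brevity.

```python
import json


def build_shared(code, text, question, tasks):
    """Return the mapped part of `shared`. Hypothetical helper.

    `tasks` is a list of (teacher note, student task) pairs.
    """
    shared = {
        "subject": "Social Studies",
        "standard_code": code,
        "standard_text": text,  # verbatim
        "anchor_task": question,  # the essential/compelling question
    }
    # One faceted task per key: t1, t2, ...
    for n, (teacher, student) in enumerate(tasks, start=1):
        shared[f"t{n}"] = {"teacher": teacher, "student": student}
    return shared


# Placeholder values only.
shared = build_shared("[code]", "[standard text]", "[question]", [("[note]", "[task]")])
print(json.dumps({"shared": shared}, indent=2))
```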

---

Copyright 2026 Anthropic, PBC · Copyright 2026 Learning Commons · SPDX-License-Identifier: Apache-2.0
