# Make the Claude Docs and the Design canvas

Use this when 5b found a **Design** type. One canvas per lesson holds the Design pages: US-Letter
pages the teacher edits in place in Claude and exports as a PDF to print.

`differentiation.json` is the content. Everything in a document goes into its Doc or onto its pages,
and shared wording is used word for word. Its blocks say what a thing is, not how it looks. A
`workspace`, for example, just means room to write, so design each block in whatever way serves the
page.

## Decide what each document becomes

Each `differentiation.json` document becomes either a Claude Doc or Design pages on one Design
canvas. Go by what the document needs, not what it's called. Make it a Claude Doc when exact format
and style don't matter to its reader, such as a plan an adult reads. Make it Design pages as soon as
element placement, spacing, font size or blank space matters, or it must print exactly as laid out,
as with a worksheet students write on. Each tier worksheet is such a page, so make it
Design pages. The teacher plan is a plan an adult reads, so it is a Claude Doc when Claude Docs
functionality is available. Without Claude Docs functionality, make every document Design pages.
When uncertain, go with Design pages.
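
A minimal sketch of that choice, to show the order the rules apply in. The function and its two
inputs are hypothetical names; `layout_matters` stands for your own judgment of the document.

```python
def choose_format(layout_matters, docs_available):
    """Return "doc" or "design" for one document (hypothetical helper).

    layout_matters is True when placement, spacing, font size, blank space or
    exact printing matters, False when none of them does, and None when unsure.
    """
    if not docs_available:
        return "design"  # without Claude Docs, every document is Design pages
    if layout_matters is False:
        return "doc"  # such as a plan an adult reads
    return "design"  # layout matters, or the call is uncertain
```

Only a clear "layout doesn't matter" produces a Doc; every other case falls through to Design pages.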

## Create the canvas

Skip the canvas if no document became Design pages. Otherwise create it from the Design type with
just the lesson title; you write the artboards afterwards. The reply gives you the Design type's own
instructions and the canvas link. From then on, follow those instructions for how to write the
canvas's data and format each artboard. Reading and writing the canvas's data may need a second
tool; load it before deciding you can't write to it. If you can't create the canvas or can't write
to it, make every document a Word file with `rendering/docx.md` and don't mention a canvas.

If a design system is marked as the default, or the teacher names one, use it. Otherwise don't ask
about one.

## Give every printed page its own artboard

Give each document its own canvas page with a plain name, such as "Teacher plan", "Group A
worksheet", "Group B worksheet" or "Group C worksheet". Keep all of a document's artboards on its
page, and open the canvas on the first document's page. That way exporting one page's artboards
gives exactly that document.

Every printed page is its own fixed US-Letter artboard, 816 × 1056 px, one per sheet of paper,
laid out left to right in reading order. Name each one for its document and page number, like
`worksheet_group_a-p1`, `worksheet_group_a-p2`, and use the plain name as its title. The worksheets
are always fixed pages, never tall or flowing ones.
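
One way to plan a document's artboards is sketched here. The `Artboard` fields, the helper name and
the gap between pages are assumptions for illustration; the Design type's own instructions decide
the real data format.

```python
from dataclasses import dataclass

PAGE_W, PAGE_H = 816, 1056  # US Letter, 8.5 x 11 inches at 96 px per inch
GAP = 48  # assumed space between neighboring artboards


@dataclass(frozen=True)
class Artboard:
    """Hypothetical planning record, not the canvas's actual schema."""

    name: str
    title: str
    x: int
    width: int = PAGE_W
    height: int = PAGE_H


def artboards_for(doc_id, title, page_count):
    """One fixed-size artboard per sheet, left to right in reading order."""
    return [
        Artboard(name=f"{doc_id}-p{n}", title=title, x=(n - 1) * (PAGE_W + GAP))
        for n in range(1, page_count + 1)
    ]
```

`artboards_for("worksheet_group_a", "Group A worksheet", 2)` yields `worksheet_group_a-p1` and
`worksheet_group_a-p2`, both carrying the plain name as their title.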

Plan each page's height before you write it, so its elements add up to no more than the page holds.
Anything rendered past a page's edge is cut off. Fill each page before starting the next:
a new page begins when the next task or section will not fit, or where `differentiation.json` starts
one. A writing space or grid that is last on a page runs down to the bottom margin, with the extra
height going to the space someone writes in, never to a header.
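
The height budget can be sketched as a greedy fill. The half-inch margin and the block keys
(`height`, `new_page`, `writable`) are assumptions, not fields of `differentiation.json`, and each
block stands for a whole task or section with any spacing already counted in its height.

```python
PAGE_H = 1056  # artboard height in px
MARGIN = 48  # assumed half-inch print margin, top and bottom
USABLE = PAGE_H - 2 * MARGIN


def paginate(blocks):
    """Split blocks (dicts with hypothetical keys) into pages that never overflow."""
    pages, current, used = [], [], 0
    for block in blocks:
        if block["height"] > USABLE:
            raise ValueError("block is taller than one page; split or shrink it")
        # Break when the file asks for a new page or the block will not fit.
        if current and (block.get("new_page") or used + block["height"] > USABLE):
            pages.append(current)
            current, used = [], 0
        current.append(dict(block))  # copy so the caller's heights stay unchanged
        used += block["height"]
    if current:
        pages.append(current)

    # A page that ends in writing space stretches that space to the bottom margin.
    for page in pages:
        spare = USABLE - sum(b["height"] for b in page)
        if page[-1].get("writable"):
            page[-1]["height"] += spare
    return pages
```

Treating a task as one block keeps its prompt on the same sheet as its writing space.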

Write the canvas's settings first: the full list of artboards in order, the canvas pages (one per
document, named for it), and which canvas page it opens on. Then write the artboards, one batch per
document, each on its document's canvas page.

## Design freely

These are real classroom handouts. Make them the way a gifted teacher with a designer's eye would:
warm, visual, generous, and instantly clear about what to do first. Use big, friendly type for young
readers. Color, illustration, picture cues and emoji are welcome. (The Design type's "never emoji"
rule is about icons in polished design work; picture cues on a child's page are fine, and they print
fine.) Put a home-language gloss beside key words when the teacher named a language. Give the rule
or big idea a place of honor. Leave open room to write. Vary the layout to fit the task, not the
other way round.

## Draw math figures with Python

Draw any figure that has to be exact (ticks on the lines, labels that don't collide, true size on
paper) with a short Python script you write and run each time, not by hand in HTML. Use matplotlib
if the sandbox has it (it lays out axes, ticks, labels and charts, and writes both formats:
`fig.savefig("figure.svg")`, `fig.savefig("figure.png")`); otherwise write plain SVG from the
standard library. Size the figure in inches (`figsize`, or 96 px per inch in SVG) so it prints at
true size, and put the `<svg>` element on the artboard. A Claude Doc takes an uploaded picture, not
pasted SVG (an uploaded SVG drops out of its Word and PDF exports), so save a PNG for a Doc. Draw a
figure once and reuse it wherever it appears.
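
A minimal sketch of the matplotlib route, assuming a simple bar chart: it draws once, saves both
formats, and returns the bare `<svg>` element for an artboard. The helper names, the 5 × 3 inch size
and the 300 dpi PNG are assumptions.

```python
from pathlib import Path


def svg_element(svg_text):
    """Drop the XML declaration and DOCTYPE that come before the <svg> element."""
    return svg_text[svg_text.index("<svg"):]


def draw_bar_chart(labels, values, stem="figure"):
    """Write <stem>.svg and <stem>.png, then return the <svg> element (hypothetical helper)."""
    import matplotlib  # imported here so svg_element works without matplotlib

    matplotlib.use("Agg")  # file output only, no display needed
    import matplotlib.pyplot as plt

    fig, ax = plt.subplots(figsize=(5, 3))  # inches on paper (assumed size)
    ax.bar(labels, values, color="white", edgecolor="black")  # survives a photocopier
    fig.tight_layout()  # fits the labels inside the figure without resizing it
    fig.savefig(f"{stem}.svg")
    fig.savefig(f"{stem}.png", dpi=300)  # assumed resolution for the Doc picture
    plt.close(fig)
    return svg_element(Path(f"{stem}.svg").read_text(encoding="utf-8"))
```

Leave `bbox_inches="tight"` off the `savefig` calls: it crops the output, so the saved figure would
no longer match `figsize`.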

Figures worth drawing this way: coordinate planes (blank, or with a plotted line, points, or a
polygon and its reflected image), number lines (ticks, arrows, marked points, relabeled ticks), grid
or dot paper, bar and line charts (blank or filled in), fraction bars, clock faces (with or without
hands), labeled shapes (side labels, vertex letters, angle arcs, right-angle marks, a dashed height
or diagonal), circles (radius, diameter, chord), and angles (two rays, an arc, its measure).
Anything else is built from lines, polygons, circles, arcs, dots and text.

Draw in black on white so it photocopies. Grid cells are square and at least a quarter inch (−8 to 8
is 16 cells, about 4 inches), and a number line students mark runs most of the page's width. A figure
students plot or mark on is drawn blank.
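
For the standard-library route, a blank coordinate plane might look like this sketch. The function
name, the padding, the stroke widths and labeling every second line are assumptions.

```python
PX_PER_INCH = 96


def blank_plane(lo, hi, cell_in=0.25, pad_in=0.375):
    """Return an SVG grid from lo to hi on both axes, with square cells (hypothetical helper)."""
    if cell_in < 0.25:
        raise ValueError("grid cells must be at least a quarter inch")
    cell, pad = cell_in * PX_PER_INCH, pad_in * PX_PER_INCH
    span = (hi - lo) * cell
    size = span + 2 * pad  # padding leaves room for labels outside the grid
    parts = [
        f'<svg xmlns="http://www.w3.org/2000/svg" width="{size:g}" height="{size:g}" '
        f'viewBox="0 0 {size:g} {size:g}" font-family="sans-serif" font-size="16">',
        f'<rect width="{size:g}" height="{size:g}" fill="#ffffff"/>',
    ]
    for v in range(lo, hi + 1):
        x = pad + (v - lo) * cell
        y = size - x  # SVG y grows downward, so mirror it
        stroke = f'stroke="#000000" stroke-width="{2 if v == 0 else 0.5}"'  # axes are heavier
        parts.append(f'<line x1="{x:g}" y1="{pad:g}" x2="{x:g}" y2="{pad + span:g}" {stroke}/>')
        parts.append(f'<line x1="{pad:g}" y1="{y:g}" x2="{pad + span:g}" y2="{y:g}" {stroke}/>')
        if v % 2 == 0:  # assumed: label every second line so labels don't collide
            label = str(v).replace("-", "\u2212")  # true minus sign
            parts.append(
                f'<text x="{x:g}" y="{pad + span + 20:g}" text-anchor="middle">{label}</text>'
            )
            parts.append(f'<text x="{pad - 6:g}" y="{y + 5:g}" text-anchor="end">{label}</text>')
    parts.append("</svg>")
    return "\n".join(parts)
```

`blank_plane(-8, 8)` gives a 384 px (4 inch) grid inside a 456 px square.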

## Keep them printable

The pages will be printed in black and white and often photocopied. Color may appear, but nothing
may depend on it. Every page's background must be plain white (#ffffff). Titles and table headers
are dark text (never white text on a filled bar, which photocopies as a black block). Keep a print
margin. Body text is at least 12 point (16 px), and a label on a writing space is the same size as the
question it answers.

An answer space is white space under its prompt with nothing drawn around it: no border, however
faint, no rounded corners, no fill. Size it by grade: a 2nd grader's answer needs close to three
inches of height, a 10th grader's at least an inch and a half.

A blank within a sentence is writing space for students, not a placeholder: make it as long as the
words that go there, about 2 inches for one word and the rest of the line for a phrase, longer for
younger students. Set a height on every row someone writes in: about an inch and a half for a
student's cell, up to two for the youngest. A row left to size itself around empty cells collapses
to almost nothing.
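
These sizes translate to pixels at 96 per inch. A minimal sketch, assuming artboards accept HTML with
inline styles and that a blank is drawn as an underline; the helper names are hypothetical.

```python
from html import escape

PX_PER_INCH = 96


def px(inches):
    """Convert inches on paper to whole pixels."""
    return round(inches * PX_PER_INCH)


def answer_space(height_in):
    """Plain white space with a fixed height: no border, corners or fill."""
    return f'<div style="height:{px(height_in)}px"></div>'


def word_blank(width_in=2):
    """An in-sentence blank, drawn as an underline (an assumed style)."""
    return (
        f'<span style="display:inline-block;width:{px(width_in)}px;'
        'border-bottom:1px solid #000"></span>'
    )


def writing_row(label, height_in=1.5):
    """A table row with an explicit height, so the empty cell cannot collapse."""
    return f'<tr style="height:{px(height_in)}px"><td>{escape(label)}</td><td></td></tr>'
```

A 2nd grader's `answer_space(3)` is 288 px tall, and a default `writing_row` is 144 px.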

Handwriting lines go only under full-sentence answers: by default in K–5, and from grade 6 up when
the teacher asks for them. Students do their math work in open space, but a math task whose answer
is a written response follows the regular rules for handwriting lines. When you draw lines, make sure
they are all the same distance apart.
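
Both rules fit in a few lines. In this sketch the function names, kindergarten as grade 0 and the
half-inch gap are assumptions.

```python
def needs_lines(grade, full_sentence, teacher_asked=False):
    """Whether an answer gets handwriting lines (assumes kindergarten is grade 0)."""
    return full_sentence and (grade <= 5 or teacher_asked)


def line_offsets(height_px, gap_px=48):
    """Evenly spaced y offsets inside the space; 48 px (half an inch) is an assumed gap."""
    # One fixed step keeps every gap equal; range stops short of the bottom edge.
    return list(range(gap_px, height_px, gap_px))
```

Computing every offset from one step avoids the uneven gaps that come from placing lines by hand.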

A number line or other drawing keeps its end labels and marks inside its own box with room to spare,
since whatever touches the edge is cut off. Put Name and Date where students expect them.
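
To keep a number line clear of its edges, reserve the padding first and fit the ticks inside it. A
sketch in plain SVG; the function name, the 7 inch width and the half-inch padding are assumptions.

```python
PX_PER_INCH = 96


def number_line_svg(lo, hi, width_in=7, pad_in=0.5):
    """Return a blank number line from lo to hi as SVG (hypothetical helper)."""
    width, pad = width_in * PX_PER_INCH, pad_in * PX_PER_INCH
    height, y = 72, 28  # assumed box height and axis position
    step = (width - 2 * pad) / (hi - lo)  # end ticks sit a full pad in from each edge
    left, right = pad / 2, width - pad / 2  # arrow tips stop halfway into the padding
    parts = [
        f'<svg xmlns="http://www.w3.org/2000/svg" width="{width:g}" height="{height}" '
        f'viewBox="0 0 {width:g} {height}" font-family="sans-serif" font-size="16">',
        f'<line x1="{left:g}" y1="{y}" x2="{right:g}" y2="{y}" stroke="#000" stroke-width="2"/>',
        f'<polygon points="{left:g},{y} {left + 10:g},{y - 5} {left + 10:g},{y + 5}"/>',
        f'<polygon points="{right:g},{y} {right - 10:g},{y - 5} {right - 10:g},{y + 5}"/>',
    ]
    for v in range(lo, hi + 1):
        x = pad + (v - lo) * step
        label = str(v).replace("-", "\u2212")  # true minus sign
        parts.append(f'<line x1="{x:g}" y1="{y - 8}" x2="{x:g}" y2="{y + 8}" stroke="#000"/>')
        parts.append(f'<text x="{x:g}" y="{y + 32}" text-anchor="middle">{label}</text>')
    parts.append("</svg>")
    return "\n".join(parts)
```

At 7 inches the line runs most of the page's width, and the end labels are centered 48 px in from
the box's edges.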

A translation or an extra printable goes on its own page of the same canvas, as another series of
artboards.

Draw cut-outs at true size.

Put nothing on a page that only works on a screen.

A graphic the teacher projects goes on its own Design canvas page instead, named "Teacher figures".

## Write the Claude Docs

Claude Docs' own instructions tell you how to create and edit a Doc. Make a Doc for each document
that became one, teacher plan first, titled with the lesson and the document's name. Put everything
from that document in `differentiation.json` into the Doc, in the same order. A `number_line` goes
into the Doc as a picture, added the way Claude Docs' instructions say. Read the first Doc back before
writing the rest. If a Doc can't be created, make that document Design pages instead and don't
mention Docs to the teacher.

A `callout` is something the teacher has to find at a glance in the middle of a lesson, so in a Doc
it stands apart from the script around it: a block of its own (a quote block or a one-cell table)
with its label in bold on the first line.

## Check before you hand it over

Read the Docs and artboards back and compare them with `differentiation.json`. Each worksheet should
set the tasks the plan says it does: the same number of tasks, with the same numbers and
level of thinking, and only the scaffolding and extension differing between groups. Everything a
worksheet uses should be named in the plan. The exit ticket should read the same everywhere it
appears. A number line the plan talks about is there to see, in the Doc or on the Teacher figures
page. Nothing students read or use belongs on a page unless it's in the file, decoration aside. If
you added something while designing, put it in `differentiation.json` and the plan first. Fix any
mismatch.
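
The word-for-word part of this check can be scripted. A minimal sketch that takes what you read
back as a string, along with the expected strings you have already pulled out of
`differentiation.json`; the helper names are hypothetical.

```python
import re
from html import unescape


def squash(text):
    """Remove all whitespace so line wraps and indentation don't count as differences."""
    return re.sub(r"\s+", "", text)


def missing_wording(expected, rendered):
    """Return the expected strings that do not appear in the rendered page or Doc."""
    # Strip tags first, then decode entities, so "&lt;" isn't mistaken for a tag.
    visible = squash(unescape(re.sub(r"</?[A-Za-z][^>]*>", "", rendered)))
    return [text for text in expected if squash(text) not in visible]
```

Running it with the exit ticket against each document flags any copy that drifted. It only finds
missing wording; added text and the level of thinking still need a read-through.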

## Tell the teacher

Say in plain words what you made and where, with the links. Tell them they can print after exporting
to PDF. Ask them for any changes they want to make. Don't talk about tools or formats.

## Revise later

Change `differentiation.json` first (5d). In a Claude Doc, edit just that part. If part of the Doc
reads differently from what you wrote, a person changed it; leave it alone unless it's the part you
were asked to change. On the canvas, read each affected artboard and keep the teacher's edits.
Change only what was asked and rewrite just the affected artboard; never recreate the canvas.

---

Copyright 2026 Anthropic, PBC · Copyright 2026 Learning Commons · SPDX-License-Identifier: Apache-2.0
