# Word path — the documents as editable Word files

On this path every document is a Word file; do not create an artifact or a Claude Doc. The only
format name you use in your prose is "Word document". Never link to or name the `.html` files that
the render command also writes.

## 1. `differentiation.json` is already written (5a)

Before rendering, read the "Word path only" part of `references/differentiation-json.md` (how the
renderer reads headings, tables, writing space, and print-safety) and adjust `differentiation.json`
if needed. The subject file's document templates apply here as written.
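
Malformed JSON is the usual cause of a failed render, so a syntax check after any adjustment can
save a rerun. A minimal sketch, assuming `python3` is available; `check_json` is a hypothetical
helper, not part of `scripts/`. It checks syntax only, not whether the content matches
`references/differentiation-json.md`.

```bash
# Hypothetical helper (not part of scripts/). Assumes python3 is on PATH.
# Succeeds silently on valid JSON; on a parse error, json.tool reports the
# line and column on stderr and exits non-zero.
check_json() {
  python3 -m json.tool "$1" > /dev/null
}
```

Run it as `check_json differentiation.json` and fix whatever position it reports.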

## 2. Render all four Word documents — one command, same turn

```bash
bash scripts/render_all.sh differentiation.json "$OUTPUT_DIR"
```

This writes `$OUTPUT_DIR/teacher_plan.docx`, `$OUTPUT_DIR/worksheet_group_a.docx`,
`$OUTPUT_DIR/worksheet_group_b.docx`, and `$OUTPUT_DIR/worksheet_group_c.docx` in one invocation,
plus `.html` and `differentiation.json` working files. Render straight into `$OUTPUT_DIR` and leave
everything the script writes in place: later revision turns re-render from the working files, even
though the teacher sees only the Word documents.

Then list `$OUTPUT_DIR` and confirm that every document has both its `.docx` and its `.html` file;
if either is missing or tiny, rerun the script. Present all four Word documents to the teacher
together, attaching the teacher plan last so it lands on top (chat surfaces stack newest-first).

If the script errors, fix `differentiation.json` (the cause is almost always malformed JSON) and
rerun. If file generation fails entirely, say so clearly; do not silently fall back to a chat-only
delivery. **Do not open, cat, head, or grep the renderer scripts** (everything in `scripts/`);
their behavior is fully specified here.
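
The "missing or tiny" check can be sketched as a short loop over the four Word documents. This is a
minimal sketch that covers the `.docx` files only, and the 1024-byte cutoff for "tiny" is the
helper's own choice. `check_outputs` is a hypothetical helper, not part of `scripts/`.

```bash
# Hypothetical helper (not part of scripts/): prints one line per problem file
# and returns non-zero if any .docx is missing or tiny.
check_outputs() {
  local dir="$1"
  local min_bytes=1024  # this helper's own cutoff for "tiny"
  local status=0 name file size
  for name in teacher_plan worksheet_group_a worksheet_group_b worksheet_group_c; do
    file="$dir/$name.docx"
    if [ ! -f "$file" ]; then
      echo "missing: $file"
      status=1
      continue
    fi
    size=$(( $(wc -c < "$file") ))  # arithmetic expansion drops any padding from wc
    if [ "$size" -lt "$min_bytes" ]; then
      echo "tiny: $file ($size bytes)"
      status=1
    fi
  done
  return "$status"
}
```

Run it as `check_outputs "$OUTPUT_DIR"`; any output means the render command should be rerun.
Confirm the `.html` files by listing `$OUTPUT_DIR`.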

## 3. Revisions

After making step 5d's edits to `differentiation.json`, rerun the same command; every document
re-renders instantly. Never edit a generated document directly.
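
One way to confirm that a revision reached all four documents is to compare modification times
after the rerun, since every document re-renders on each run. A minimal sketch; `rerender` is a
hypothetical wrapper, not part of `scripts/`.

```bash
# Hypothetical wrapper (not part of scripts/): reruns the render command, then
# flags any Word document older than the edited JSON.
rerender() {
  local json="$1" dir="$2"
  local status=0 name
  bash scripts/render_all.sh "$json" "$dir" || return 1
  for name in teacher_plan worksheet_group_a worksheet_group_b worksheet_group_c; do
    # In bash, -nt is also true when the second file does not exist.
    if [ "$json" -nt "$dir/$name.docx" ]; then
      echo "stale: $dir/$name.docx"
      status=1
    fi
  done
  return "$status"
}
```

Run it as `rerender differentiation.json "$OUTPUT_DIR"`.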

---

Copyright 2026 Anthropic, PBC · Copyright 2026 Learning Commons · SPDX-License-Identifier: Apache-2.0
