---
name: k12-lesson-plan-creation
description: >
  Creates a lesson plan, student-facing materials, and observation template. Load this skill BEFORE asking the teacher any clarifying question about grade, subject, topic, standard, or timing. Use when a K-12 teacher needs a math, ELA, science, or social studies lesson built from scratch — even if grade, subject, or topic isn't yet stated. Do NOT load for grading, a rubric, assessment feedback, a quiz, or a standards lookup — answer those directly. Triggers on explicit requests (lesson plan, mini-lesson, unit plan, daily plan) and implicit teacher intent: "I'm teaching long division to 5th graders," "need to teach photosynthesis tomorrow." Core signal: teacher needs new instructional content created. A new lesson that asks for differentiated, tiered, or leveled materials is still ONE planning request — this skill produces those materials inside the lesson package; do not also invoke k12-lesson-differentiation. Not for differentiating an existing lesson (use k12-lesson-differentiation) or passage rewrites.
license: "Copyright 2026 Anthropic, PBC · Copyright 2026 Learning Commons · SPDX-License-Identifier: Apache-2.0. Complete terms in LICENSE and NOTICE."
---

# K-12 Lesson Planning

Paths here (`references/…`, `rendering/…`) are relative to this SKILL.md's folder; resolve them
to absolute paths against that folder before reading the files.
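
A minimal sketch of that resolution, assuming the location of SKILL.md is known. The helper name
`resolve_skill_path` is hypothetical.

```python
from pathlib import Path


# Hypothetical helper: the name and signature are illustrative.
def resolve_skill_path(skill_md: Path, relative: str) -> Path:
    """Return the absolute path of a file this skill names, e.g. references/math.md."""
    # Anchor on the folder holding SKILL.md, not on the current working directory.
    return skill_md.resolve().parent / relative
```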

Produces a teacher-ready, standards-aligned lesson plan, student-facing materials, and a teacher
observation template as editable, printable documents in a single output turn: Claude Docs and
Design pages when this conversation can make Design pages, Word documents otherwise. Each subject
has its own pedagogy and output mapping, kept in a subject-specific reference file; this skill
routes to the right one. Works with or without the Learning Commons Knowledge Graph.

"The teacher" throughout this skill is the user you are talking with — the same person, never
a third party. "Teacher-facing" names a document's audience: that user, as opposed to their
students.

---

## Keeping the teacher posted

Once the teacher's path is set (the draft offer answered), say in one or two sentences
what you're about to do (e.g. *"I'll look up the standard and pull supporting ideas from
curriculum lessons, then build your lesson plan, student materials, and observation
template."*).

When a task-list or to-do tool is available, also outline this skill's steps there so the
teacher can watch them check off; the only reason to skip this is that no such tool exists
in this conversation.

Use teacher language only: name what the teacher is getting, never tool names, file names,
"JSON," "rendering," or "artboards." Say "Word document" if making Word docs; otherwise, say
"your documents" or "pages." The same goes for an error: say the documents couldn't be made,
not that a script failed.

---

## Step 0 — Route (silent, before anything else)

1. **Subject.** Determine the subject of the requested lesson from the prompt and any prior
   conversation:

   - **math** — arithmetic, fractions, geometry, algebra, calculus, statistics, CCSS-M codes, IM (Illustrative Mathematics)
   - **ela** — reading, writing, phonics, literature, comprehension, vocabulary, CCSS-ELA codes (RL/RI/RF/W/L)
   - **science** — phenomena, NGSS Performance Expectations, biology/chemistry/physics/earth science, OpenSciEd
   - **social_studies** — history, civics, geography, economics, C3 inquiry arc, state social-studies standards

   Then read the matching reference file NOW:

   - math → `references/math.md`
   - ELA → `references/ela.md`
   - science → `references/science.md`
   - social studies → `references/social_studies.md`

   **Loading the matching reference file is mandatory.** Drafting a lesson without first reading the
   subject reference is a critical failure. The reference file carries the complete subject-specific
   instructions: clarify priorities, curriculum branching, grade-band structures, section structure,
   non-negotiables, and what goes on each page (its "Writing lesson.json" section — the mapping into
   the baseline file of Step 5a). Treat the loaded reference as your full skill instructions for
   this turn. If the subject is genuinely ambiguous or the prompt spans multiple subjects, ask about
   it in Step 1.

2. **Curriculum.** If the teacher names or implies a curriculum (Illustrative Mathematics,
   OpenSciEd, …), the subject file's curriculum branch covers it: each subject file carries
   its curriculum's structures and language inline (curriculum and subject are 1:1: IM→math,
   OpenSciEd→science). If the teacher uses a curriculum the subject file doesn't cover, follow
   that file's "no curriculum named" path and do not fake curriculum-specific terminology.

3. **Connector.** Check whether the Learning Commons Knowledge Graph tools (e.g.
   `find_standard_statement`) are available in this conversation. This decides which path
   Step 2 takes. The skill is fully functional without the connector.
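
The three routing decisions above can be sketched as one function. This is an illustration under
stated assumptions, not code the skill ships: `Route` and `route` are hypothetical names, the
candidate subjects are assumed to be already inferred from the prompt, only the two curricula named
above are mapped, and `find_standard_statement` stands in for the whole connector check.

```python
from dataclasses import dataclass
from typing import Optional

REFERENCES = {
    "math": "references/math.md",
    "ela": "references/ela.md",
    "science": "references/science.md",
    "social_studies": "references/social_studies.md",
}
# Assumption: only the two curricula named in Step 0 are mapped here.
CURRICULUM_SUBJECT = {"Illustrative Mathematics": "math", "OpenSciEd": "science"}


@dataclass(frozen=True)
class Route:  # hypothetical record of the Step 0 outcome
    reference: Optional[str]          # None: ask about the subject in Step 1
    curriculum_branch: Optional[str]  # None: "no curriculum named" path
    kg_connected: bool                # picks the Step 2 path


def route(subjects: set, curriculum: Optional[str], tools: set) -> Route:
    # Assumption: this one tool stands in for the whole connector.
    kg = "find_standard_statement" in tools
    if len(subjects) != 1:
        # Ambiguous or multi-subject prompt: no reference file can be chosen yet.
        return Route(None, None, kg)
    (subject,) = subjects
    covered = CURRICULUM_SUBJECT.get(curriculum) == subject
    return Route(REFERENCES[subject], curriculum if covered else None, kg)
```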

---

## Step 1 — Clarify

Read the subject file first — its clarify section defines the priorities and defaults. Ask
at most 2 clarifying questions, chosen by the subject file's priority ranking; apply the
defaults silently for everything else.

The clarifying questions and the **draft offer** (*Step 4*) go out together as ONE
structured-question round; the offer is its own question and doesn't count toward the limit of 2.
When nothing needs clarifying, the offer is asked on its own. A second round happens only
when the answers still don't say what the lesson teaches.
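
One way to picture how that round is assembled, as a sketch only: `first_round` and the
`"draft_offer"` label are hypothetical, and the real priority ranking comes from the subject file.

```python
MAX_CLARIFYING = 2
DRAFT_OFFER = "draft_offer"  # hypothetical label for the Step 4 question


def first_round(priorities: list, known: set) -> tuple:
    """Return (questions to ask now, items to fill silently with defaults)."""
    # Keep the subject file's ranking; drop what the teacher already said.
    missing = [item for item in priorities if item not in known]
    ask, use_default = missing[:MAX_CLARIFYING], missing[MAX_CLARIFYING:]
    # The offer is appended after the cap, so it never uses up one of the 2 slots.
    return ask + [DRAFT_OFFER], use_default
```

With a made-up ranking of grade, topic, timing and nothing known yet, the round asks about grade
and topic plus the offer, and timing takes its default.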

---

## Step 2 — Ground in standards

**If the Learning Commons Knowledge Graph (KG) is connected:** follow the subject's section in
`references/learning-commons-kg.md` and make its calls BEFORE drafting; skipping them when
connected is a critical failure. Extract only what each call specifies, then proceed directly to
Step 3 without summarizing findings in chat.

**If not connected:** draft from best knowledge and add this footer to the lesson plan:
*"Generated without the Learning Commons Knowledge Graph. Standards and misconceptions reflect
general best practice."* Do not invent KG citations or attribute content to curriculum
materials you have not seen.
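
The two paths can be sketched as a final check on the plan text. `check_grounding` and the
`kg_calls_made` counter are hypothetical; the footer wording is the one given above.

```python
NO_KG_FOOTER = (
    "Generated without the Learning Commons Knowledge Graph. "
    "Standards and misconceptions reflect general best practice."
)


# Hypothetical helper; kg_calls_made is an assumed count of completed KG calls.
def check_grounding(plan_text: str, kg_connected: bool, kg_calls_made: int) -> str:
    if kg_connected:
        if kg_calls_made == 0:
            # Connected but never called: the critical failure named in Step 2.
            raise RuntimeError("KG is connected but was not called before drafting")
        return plan_text
    # Not connected: keep the plan and disclose that it was not KG-grounded.
    return f"{plan_text}\n\n{NO_KG_FOOTER}"
```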

---

## Step 3 — Build the lesson

Follow the subject file's build section: curriculum branching, grade-band structure, section
structure, and non-negotiables. Respect the **Copyright guardrail** below — never reproduce
curriculum student-facing text verbatim.

---

## Copyright guardrail

Always write original content. KG curriculum materials inform structure, scope, text
selection, phenomenon selection, problem context, and lesson-arc design only — never
reproduce student-facing text, teacher notes, comprehension questions, investigation
prompts, discussion questions, activity narratives, or problem contexts verbatim from KG
curriculum materials.

If the loaded reference identifies a source curriculum (e.g., IM for math, OpenSciEd for
science) and the teacher is not curriculum-confirmed for it, never name that curriculum
anywhere in the output or in any chat message: not in headers, footnotes, rationale sections,
facilitation notes, or your message presenting the artifacts. The KG data informs the design
without being cited.
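
The naming rule lends itself to a mechanical scan. A minimal sketch, assuming each document and
chat message is available as plain text; `leaked_names` is hypothetical, and the name list covers
only the curricula mentioned above.

```python
import re

# Assumption: only the curricula named in this skill are listed.
SOURCE_CURRICULUM_NAMES = {
    "math": ["Illustrative Mathematics", "IM"],
    "science": ["OpenSciEd"],
}


def leaked_names(texts: dict, subject: str, confirmed: bool) -> list:
    """Return (location, name) for each curriculum name that must be removed."""
    if confirmed:
        return []  # the naming ban applies only when the teacher is not confirmed
    hits = []
    for location, text in texts.items():
        for name in SOURCE_CURRICULUM_NAMES.get(subject, []):
            # Whole-word, case-sensitive match so "IM" does not fire on "TIME".
            if re.search(rf"\b{re.escape(name)}\b", text):
                hits.append((location, name))
    return hits
```

A scan like this catches names only; it does not detect verbatim reproduction of curriculum text.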

---

## Step 4 — The draft offer

The teacher can choose a fast draft before the full build. The offer goes out in Step 1's
question round (structured question tool when available, chat otherwise), and its two options
are always the packet and the draft. Put the wording below in the question itself, because the
teacher may act on it without reading the chat text around it:

- Question: *Should I build a full classroom-ready packet (lesson plan + student materials, as
  editable, printable documents), or do you want to see a quick draft first?*
- Options: **Go ahead and build it** · **Quick draft first** — the lesson at a glance,
  right here in chat

**The full packet is the default.** A reply that selects the draft option or asks to see
the draft gets the draft; every other reply runs Steps 2–3 and goes straight to Step 5.
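
That default can be sketched as follows. `steps_after_offer` and the step labels are hypothetical,
and `asks_for_draft` stands for your own reading of a typed reply, not a keyword match.

```python
from typing import Optional


# Hypothetical helper; asks_for_draft is an assumed judgment about a typed reply.
def steps_after_offer(selected: Optional[str], asks_for_draft: bool) -> list:
    wants_draft = selected == "Quick draft first" or asks_for_draft
    # Grounding and building run on both branches; only the last step differs.
    last = "draft in chat" if wants_draft else "step 5"
    return ["step 2", "step 3", last]
```

A reply that picks neither option and doesn't ask for the draft falls through to the full packet.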

**The draft (when the teacher chooses it) is built on Steps 2–3, never instead of them.** Run Step 2
in full (every KG call, exactly as written) and Step 3 before sketching anything. A draft sketched
without the Step 2 grounding is a critical failure, the same failure as skipping the KG on the full
build. Then present the lesson in chat. The draft is chat text only; the documents are made at
Step 5 once the teacher approves. Show:

- one line naming the grade, topic, and the standard the lesson is anchored to (code plus
  a gist of ten words or fewer);
- a summary of at most 3 sentences (what students do and why it works for this class);
- the sequence as one bullet per phase (name, minutes, one line of what happens);
- the student work at a glance — the actual tasks students will do, enough for the
  teacher to skim and judge coverage;
- what the lesson assumes students already know — the prerequisite skills or key
  vocabulary in play — so the teacher can catch a mismatch with where their class is;
- the exit ticket.

The draft borrows its names from the documents it previews — phases, tasks, tiers,
and sections are called what the plan will call them.
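
The countable limits in the draft list (gist length, summary length, phase fields) can be checked
with a rough sketch like this one. `draft_problems` and the phase keys `name`, `minutes`, and
`what` are hypothetical, and the sentence count is an approximation based on end punctuation.

```python
import re

PHASE_FIELDS = {"name", "minutes", "what"}  # assumed key names


def draft_problems(gist: str, summary: str, phases: list) -> list:
    """Return a description of each limit the draft breaks (hypothetical helper)."""
    problems = []
    if len(gist.split()) > 10:
        problems.append("gist over ten words")
    # Split on . ! ? followed by whitespace or end of text, so "0.5" stays whole.
    sentences = [s for s in re.split(r"[.!?]+(?:\s+|$)", summary.strip()) if s]
    if len(sentences) > 3:
        problems.append("summary over 3 sentences")
    for number, phase in enumerate(phases, start=1):
        missing = sorted(PHASE_FIELDS - set(phase))
        if missing:
            problems.append(f"phase {number} missing {', '.join(missing)}")
    return problems
```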

Afterwards, ask what's next in plain chat — a typed reply can carry the changes themselves, which a
picked option cannot: *"Want anything different? Tell me here — or tell me to go ahead and I'll
create the materials (lesson plan, student materials, and observation template, as editable,
printable documents)."*

Apply change requests to the draft in chat and re-present it — changes are quick at this
stage. Step 5 runs in the turn the teacher gives the go-ahead.

---

## Step 5 — Output (one turn)

Runs right after Steps 2–3 when the teacher is getting the full packet, or in the turn the
draft is approved.

### 5a. Read references and make the common JSON

1. Read `references/output.md` in full first. It holds the hard requirements for every document's
   content: brevity, everything matches, reading level and workload, sentence supports, integrity.
2. Then read `references/lesson-json.md` and write ONE complete **`lesson.json`**, which is the
   lesson's common baseline. Every path makes its documents from it; it fixes WHAT each document
   carries, not how a page looks.
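
To show how one baseline can feed every document, here is a toy sketch. The full schema lives in
`references/lesson-json.md`; the sample content and `content_of` are this example's own.

```python
import json

# Trimmed for illustration; see references/lesson-json.md for the full schema.
LESSON = json.loads("""
{
  "shared": {"exit_ticket": "What is 3/4 of 12?"},
  "documents": [
    {"id": "lesson_plan", "audience": "teacher", "eyebrow": "Math", "title": "Lesson plan",
     "sections": [{"heading": "Exit ticket",
                   "blocks": [{"type": "from_shared", "key": "exit_ticket"}]}]},
    {"id": "student_materials", "audience": "student", "eyebrow": "Math", "title": "Worksheet",
     "sections": [{"heading": "Show what you know",
                   "blocks": [{"type": "from_shared", "key": "exit_ticket"},
                              {"type": "answer_box"}]}]}
  ]
}
""")


def content_of(lesson: dict, document: str) -> list:
    """List what a document carries, block by block."""
    # A "from_shared" block pulls shared content; other blocks are returned as written.
    page = next(entry for entry in lesson["documents"] if entry["id"] == document)
    return [
        lesson["shared"][block["key"]] if block["type"] == "from_shared" else block
        for section in page["sections"]
        for block in section["blocks"]
    ]
```

Because both documents point at the same key, both carry the same exit ticket.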

### 5b. Make every document — same turn

Check whether your artifact tool can create an artifact from a published type; if it can, look at
its type list. Take the first row that applies and read its file:

| What you have | Read |
|---|---|
| **Design** is in the type list | `rendering/claude-artifact.md` |
| Design isn't listed, or there is no such tool | `rendering/docx.md` |
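
Read top to bottom, the table amounts to this sketch. `rendering_file` is hypothetical, and `None`
is assumed to mean that no tool can create an artifact from a published type.

```python
from typing import Optional


# Hypothetical helper; type_list=None is assumed to mean "no such tool".
def rendering_file(type_list: Optional[list]) -> str:
    if type_list is not None and "Design" in type_list:
        return "rendering/claude-artifact.md"  # first row
    return "rendering/docx.md"  # second row: Design missing, or no tool
```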

After creation, if there is no student page, say so plainly ("This lesson is
oral, so there's no student handout — students will work with …"). If making the documents fails
entirely, say so; don't silently fall back to chat.

### 5c. The satisfaction ask + iteration options (every output turn)

End the turn with EXACTLY ONE closing message that does three things, in this order:

1. **If the Materials list names classroom equipment that a paper version can stand in
   for** (coins, blocks, dice, a hundred chart), leads with a bolded offer to print it:
   *"**This lesson uses base-ten blocks. Want me to make a printable set in case
   yours are short?**"* Skip the offer for anything whose content this lesson wrote (word
   cards, a source excerpt, a sorting mat with this lesson's categories); that already ships
   with the package.
2. Asks whether the teacher is satisfied with **every artifact produced** or wants changes —
   e.g. *"Take a look at the lesson plan, student materials, and observation template — anything
   you'd like me to adjust?"* Do not skip the ask.
3. Offers 3–4 high-leverage, **specific** iteration options customized to the subject and
   topic. Do not write "let me know if you want changes" — that's a non-offer. For example,
   for a 3–5 ELA reading comprehension lesson: *"Would you like to (1) add more scaffolds for
   English learners, (2) differentiate by proficiency level, or (3) adapt to be specific to
   your state standards?"*
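
The order and the option count above can be sketched as a small builder. `closing_message` and
`series` are hypothetical, and the sentences are adapted from the examples in the list; the real
wording should be tailored to the lesson.

```python
from typing import Optional


def series(items: list, word: str) -> str:
    """Join items as 'a, b, and c' (hypothetical helper)."""
    if len(items) <= 2:
        return f" {word} ".join(items)
    return ", ".join(items[:-1]) + f", {word} " + items[-1]


def closing_message(printable: Optional[str], artifacts: list, options: list) -> str:
    if not 3 <= len(options) <= 4:
        raise ValueError("offer 3 or 4 specific iteration options")
    parts = []
    if printable:
        # 1. The bolded print offer leads, and only when it applies.
        parts.append(
            f"**This lesson uses {printable}. Want me to make a printable set "
            "in case yours are short?**"
        )
    # 2. The satisfaction ask names every artifact produced.
    parts.append(
        f"Take a look at the {series(artifacts, 'and')}. Anything you'd like me to adjust?"
    )
    # 3. Numbered iteration options close the message.
    numbered = [f"({i}) {option}" for i, option in enumerate(options, start=1)]
    parts.append(f"Would you like to {series(numbered, 'or')}?")
    return "\n\n".join(parts)
```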

### 5d. Revisions — one change, every document stays in sync

- Make **targeted edits to `lesson.json` first**: content registered in `shared` (a problem, a
  source, the exit ticket, vocabulary, look-fors, the context's numbers) is edited there, once, and
  every document that pulls it follows identically.
- **Consistency sweep after any context/number/task change:** re-read every document and update
  every sentence that still mentions the old context, names, or numbers. When you are done, no
  document may reference the replaced content anywhere — stale prose is the most common consistency
  failure.
- A change aimed at one document (e.g. "more workspace on the worksheet", "add a column to the
  observation grid") stays in that document.
- Then carry the edit into the documents the way your path's rendering file says (Docs and canvas:
  update only the parts and pages whose content changed; Word: re-render).
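
The first two bullets can be sketched as an edit followed by a sweep. It walks the `documents[]`
entries and `from_shared` blocks described in `references/lesson-json.md`; `revise_shared` and
`strings_in` are this example's own helpers.

```python
import re


def strings_in(node, shared: dict):
    """Yield every string under node, following from_shared blocks into shared."""
    if isinstance(node, str):
        yield node
    elif isinstance(node, list):
        for item in node:
            yield from strings_in(item, shared)
    elif isinstance(node, dict):
        if node.get("type") == "from_shared":
            yield from strings_in(shared.get(node["key"]), shared)
        else:
            for value in node.values():
                yield from strings_in(value, shared)


def revise_shared(lesson: dict, key: str, new_value, old_terms: list) -> list:
    """Edit shared content once, then return (document, term) for stale mentions."""
    lesson["shared"][key] = new_value  # every "from_shared" block now follows
    stale = []
    for document in lesson["documents"]:
        for text in strings_in(document, lesson["shared"]):
            for term in old_terms:
                # Whole-word match so an old "12" does not flag a valid "120".
                if re.search(rf"\b{re.escape(term)}\b", text, re.IGNORECASE):
                    stale.append((document["id"], term))
    return stale
```

An empty result only means the listed terms are gone; paraphrases of the old context still need
the re-read.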
