# ELA — lesson pedagogy

Loaded by `k12-lesson-plan-creation` when the subject is **ELA**.

## Clarify

Before asking anything, assess the following from all available conversation signals:

**1. State detection.** Scan the conversation for any state signal: the teacher names a state, uses state-specific codes (TEKS, SOL, OAS, CA-CCSS, etc.), or says "I teach in [state]." If found, store it as `state = [state name]`, pass it as the jurisdiction in the KG standard lookup, and update the default standards framework to match.

**2. Grade band.** Determine from grade level which band applies:
- **K–2**: foundational literacy — phonics/decoding OR read-aloud/comprehension (infer from standard; RF standards = phonics lesson; RL/RI standards = comprehension lesson)
- **3–5**: transitional comprehension
- **6–8**: literary and rhetorical analysis
- **9–12**: sophisticated analysis and argument

**3. Anchor text.** Note whether the teacher has specified a text. If not, select one appropriate to the grade and standard, either from training knowledge or from the KG lesson-materials call (see learning-commons-kg.md). Flag your own selection as [suggested] in Section 1 (At a glance).

The anchor text's Materials line says where the text comes from, so the teacher can put
it in front of students. Public-domain text ships with the package. Copyrighted text
is cited — title, author, date, source — and the teacher provides copies; say so in chat
as well. Include a URL only after confirming it resolves; otherwise the citation stands
on its own. Example: *"Ain't I a Woman?" — Sojourner Truth, 1851 — public domain, ships
on the student page; full text: https://www.nps.gov/articles/sojourner-truth.htm
(confirmed).*

When key information is missing, ask. Priority: (1) grade level if missing, (2) topic or text if missing, (3) lesson type for K–2 if the standard doesn't settle it, (4) state if not inferable. Infer everything else. Defaults applied silently: 45–60 min (K–2: plan for 45 min), universal access design, and CCSS (overridden by the detected state's framework when state detection finds one).
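
A minimal sketch of the grade-band lookup and the question priority above. The function names and the `ctx` keys (`grade`, `topic`, `text`, `lesson_type`, `state`) are hypothetical, and `lesson_type` is assumed to be filled in already whenever the standard settles it.

```python
def grade_band(grade):
    """Map "K" or 1-12 to one of the four grade bands."""
    g = 0 if str(grade).upper() == "K" else int(grade)
    if not 0 <= g <= 12:
        raise ValueError(f"not a K-12 grade: {grade!r}")
    if g <= 2:
        return "K-2"
    if g <= 5:
        return "3-5"
    if g <= 8:
        return "6-8"
    return "9-12"


def missing_questions(ctx):
    """List what to ask, in priority order (ctx keys are hypothetical)."""
    ask = []
    grade = ctx.get("grade")
    if grade is None:
        ask.append("grade")
    if not (ctx.get("topic") or ctx.get("text")):
        ask.append("topic_or_text")
    # Lesson type only matters once the grade is known to be K-2.
    if grade is not None and grade_band(grade) == "K-2" and not ctx.get("lesson_type"):
        ask.append("lesson_type")
    if not ctx.get("state"):
        ask.append("state")
    return ask


print(missing_questions({"grade": 1, "topic": "magic-e"}))  # ['lesson_type', 'state']
```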

---

## Standards grounding

Follow **Step 2 — Ground in standards** in SKILL.md: if the Learning Commons Knowledge Graph
is connected, use the ELA section of `references/learning-commons-kg.md`; if not,
proceed from best knowledge and add the disclaimer footer.

## Build the lesson

**For all lessons**

Include at least one visual scaffold that appears concretely on the student page (a
`fill_table` organizer or an annotation key). Register it in `shared` and pull it via
`from_shared` so the same scaffold appears in the lesson plan with the teacher-facing
rationale beside it.
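
A rough sketch of registering one scaffold and pulling it onto both pages. The `{type: from_shared, key: ...}` shape comes from this file; the key `evidence_organizer` is an example name, and the `fill_table` fields and the `paragraph` block follow the schema in `references/lesson-json.md`.

```python
# Example key; the schema lives in lesson-json.md.
shared = {
    "evidence_organizer": {
        "type": "fill_table",
        "headers": ["Claim", "Evidence", "Reasoning"],
        "blank_rows": 3,
    }
}

pull = {"type": "from_shared", "key": "evidence_organizer"}
student_blocks = [dict(pull)]
plan_blocks = [
    dict(pull),
    # The teacher-facing rationale.
    {"type": "paragraph", "text": "Why: ties each claim to cited evidence."},
]


def pulled_keys(blocks):
    """Return the shared keys that a list of blocks references."""
    return {b["key"] for b in blocks if b["type"] == "from_shared"}


# Scaffolds that are registered and pulled onto both pages.
on_both = pulled_keys(student_blocks) & pulled_keys(plan_blocks) & set(shared)
```

Because both pages point at one definition, an edit to the organizer reaches the student page and the lesson plan together.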

Keep both the overall timing and each section's timing realistic; do not overload the lesson.
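
One possible check on total time, using the minute ranges this file gives for a default lesson, a single-pattern phonics lesson, and a full literacy block. The window names, the helper, and the sample phase minutes are hypothetical; the check covers the total only, not whether each phase is realistic.

```python
# Ranges in minutes, taken from this file; the labels are hypothetical.
WINDOWS = {"default": (45, 60), "single_pattern": (30, 40), "full_block": (60, 80)}


def fits_window(phases, kind="default"):
    """Return (total minutes, whether the total falls inside the window)."""
    low, high = WINDOWS[kind]
    total = sum(minutes for _, minutes in phases)
    return total, low <= total <= high


# Illustrative minutes only.
arc = [("Warm-up", 5), ("Teach", 10), ("Guided", 10), ("Independent", 8), ("Exit ticket", 5)]
print(fits_window(arc, "single_pattern"))  # (38, True)
```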

---

### Grade band — apply before drafting

Grade band is the primary structural branch. Determine the band from the grade level and apply the matching structure.

---

#### K–2: Foundational Literacy

Determine lesson type from the target standard:
- **RF standards** (Foundational Skills) → **Lesson Type A: Phonics/Decoding**
- **RL/RI standards** (Reading Literature / Informational) → **Lesson Type B: Comprehension via Read-Aloud**

Both types share a brief phonics review warm-up; they differ in primary focus.
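
The RF versus RL/RI rule can be sketched as a lookup on the standard code. This assumes CCSS-style codes such as `RF.1.3`; the function name is hypothetical, and codes without one of these strand prefixes fall through to asking the teacher.

```python
import re


def k2_lesson_type(standard_code):
    """Return "A" (phonics), "B" (read-aloud), or None when the code doesn't say."""
    # Assumes a CCSS-style strand prefix appears somewhere in the code.
    match = re.search(r"\b(RF|RL|RI)\.", standard_code.upper())
    if match is None:
        return None  # e.g. a state code: ask the teacher for the lesson type
    return "A" if match.group(1) == "RF" else "B"


print(k2_lesson_type("RL.K.2"))  # B
```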

**Lesson Type A — Phonics/Decoding (RF standards)**

Student-page word work is set in big type a child points to and reads — never as paragraph runs of
words (Word path: a `display: "large"` table). Word lists for a pattern contain only that pattern
plus graphemes already taught; read each word aloud to confirm every letter behaves as taught. The
exit ticket has the child read 3–4 target-pattern words aloud to the teacher (include one contrast
word, e.g. short-a among a_e); dictation words are spoken by the teacher and never printed on the
child's ticket.
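
A spelling-level screen for an a_e word list might look like the sketch below. The helper name, the taught graphemes, and the sample words are all hypothetical, and the screen only looks at letters.

```python
import re


def off_pattern_a_e(words, taught_consonants):
    """Return words that are not taught consonant(s) + a + taught consonant + e."""
    # Longest graphemes first so digraphs like "sh" are tried before single letters.
    alts = "|".join(sorted(map(re.escape, taught_consonants), key=len, reverse=True))
    pattern = re.compile(rf"(?:{alts})*a(?:{alts})e")
    return [w for w in words if not pattern.fullmatch(w.lower())]


# Hypothetical scope and sequence: "g" and "r" are not taught yet.
taught = ["b", "c", "h", "k", "l", "m", "n", "p", "t", "v", "sh"]
print(off_pattern_a_e(["cake", "shape", "rain", "game", "have"], taught))
# ['rain', 'game']
```

"have" passes the screen even though its a is short, which is why the read-aloud check is still required.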

Match the lesson's scope to the request: a single-pattern introduction ("a lesson on
magic-e") is a focused 30–40 minute lesson — warm-up on the prerequisite sound, teach the
pattern, guided practice, independent practice, exit ticket — covering ONE pattern (a_e
alone, with the others as later lessons). When the teacher names a whole category
("r-controlled vowels"), the lesson covers the category's distinct sounds — ar, or, and
er/ir/ur treated as one, since all three spell the same sound. The full block below applies when
the teacher asks for their complete literacy block.

The cited standard matches the skill taught: a hearing/blending lesson (oral, no print)
cites the phonological-awareness standard family (`RF.*.2`, e.g. RF.1.2), and a
decoding/spelling lesson cites phonics (`RF.*.3`). A lesson whose scope says "oral
identification only" never carries a decode-words standard.
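
A small sketch of that skill-to-standard check, assuming short CCSS codes of the form `RF.<grade>.<family>` with an optional sub-letter. The function name and the `oral_only` flag are hypothetical.

```python
import re


def standard_matches_skill(code, oral_only):
    """True when an oral lesson cites family 2 or a print lesson cites family 3."""
    # Assumed code shape: RF.K.2, RF.1.3, RF.1.3a, RF.1.3.a
    match = re.fullmatch(r"RF\.(K|[1-5])\.([1-4])(\.?[A-Z])?", code.upper())
    if match is None:
        return False
    return match.group(2) == ("2" if oral_only else "3")


print(standard_matches_skill("RF.1.3", oral_only=True))  # False
```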

Full literacy block (60–80 min, when the teacher asks for their whole block): a typical arc
is Phonological Awareness (oral only, no print) → Phonics (explicit phoneme-grapheme mapping;
decode and spell together; real and nonsense words) → Decodable Practice (connected text
using only patterns already taught plus known high-frequency words) → Read-Aloud (complex,
content-rich text — nonfiction at least half the time; oral text-dependent questions) →
Vocabulary & Discussion (2 Tier 2 words) → Shared Writing (co-construct 1–2 sentences) →
Exit Ticket (one word-reading item + one word-spelling item on the target pattern).

**Lesson Type B — Comprehension via Read-Aloud (RL/RI standards)**

A typical arc: Phonics Warm-Up (5 min, brief review) → Read-Aloud (teacher reads the anchor
text aloud, stopping at planned points for oral text-dependent questions) → Text-Dependent
Discussion (oral think-pair-share; questions progress from general understanding → key
details → vocabulary → simple inference; every student responds) → Vocabulary (2 Tier 2
words with definition, context, examples) → Shared Writing (co-construct a written response
using the target words) → Exit Ticket (one oral or simple written comprehension question).

**Non-negotiables for K–2:** no three-cueing (no picture, context, or first-letter guessing
to identify words); decodable text for phonics practice, not leveled or predictable text;
read-aloud is instructional — complex, content-rich text chosen deliberately.

---

#### Grades 3–5: Transitional Comprehension

A typical arc — scale it to the request: Launch (activate prior knowledge with one focused
prompt; let students grapple with the text fresh) → Close Reading (anchor text at grade-level
complexity, no leveling; first read for gist, second read with an assigned annotation
purpose) → Discussion (all students write before speaking — Think-Write-Pair-Share; questions
progress from general understanding → key details → vocabulary/structure → author's craft) →
Vocabulary (2 Tier 2 words with text context; students use them in the writing task) →
Writing Task (text-dependent: "Using evidence from paragraphs ___ and ___, explain how the
author shows…"; opinion in grades 3–4, argument with evidence in grade 5) → Exit Ticket (one
text-dependent question requiring inference or craft analysis).

**Non-negotiables for 3–5:** complex text for all students — scaffold access through
re-reading, discussion, and vocabulary, never an easier substitute; text-dependent questions
only; write before speaking in every discussion.

---

#### Grades 6–8: Literary and Rhetorical Analysis

A typical arc — scale it to the request: Launch (compelling question; brief unshared
quick-write students revisit at the end) → Close Reading (annotate with an assigned
analytical lens — claim development, craft moves, evidence for the central idea; partner
annotation comparison) → Structured Discussion (Think-Write-Pair-Share into whole-class
discussion moving from literal comprehension to analysis; fishbowl or Socratic Seminar for
grade 8 or strong groups; debrief discussion quality, not just content) → Vocabulary & Craft
(1–2 Tier 2 words plus one craft focus — students analyze effect, not just identify) →
Writing Task (claim + evidence + reasoning; model the structure in 6–7; counterclaim by
grade 8) → Formative Check (return to the Launch quick-write: how has your thinking
changed, and what evidence would you cite now?).

**Non-negotiables for 6–8:** analysis, not summary — the task requires an arguable claim the
text must be cited to support; pair a literary text with an informational source where
possible; counterclaim in argument by grade 8.

---

#### Grades 9–12: Rhetorical Sophistication and Sustained Argument

A typical arc — scale it to the request: Launch (a precise, genuinely arguable question;
students write independently, no discussion yet) → Close Reading (annotate for a specific
analytical lens; multiple reads with different purposes if the passage is short; keep the
complexity — it's the point) → Academic Discussion (student-to-student; teacher probes, does
not direct; Socratic Seminar references specific passages by line; debrief content and
discussion quality) → Craft & Language (one precision craft move; students analyze effect and
intent) → Writing Task (sustained analytical or argumentative response: arguable claim +
textual evidence + analysis; counterclaim in argument) → Formative Check (students assess
their own opening argument: what evidence would you add or revise?).

**Non-negotiables for 9–12:** analysis of *how* and *why*, not just *what* — effect on a
specific audience in a specific rhetorical context; full texts at full difficulty (no
excerpting around hard passages, no summaries in place of originals, no pre-explaining);
counterclaim by grade 11, and rhetorical analysis attends to audience, purpose, and context.

---

### Section structure — all grade bands

1. **At a glance** — standard verbatim in a `special` callout (the ONE verbatim quote — everywhere else standards go by code + a short gist); a one-line lesson arc naming the phases with minutes so the period's shape is visible before any detail; anchor text (title + genre + Lexile if known, or [suggested] flag); materials list — name each item plainly (e.g. "Picture cards, 18")
2. **Learning goal** — Big Idea (enduring understanding, 1 sentence tied to the text and unit); SWBAT bullets drawn from KG learning components (learning-commons-kg.md, ELA call 2), naming specific sub-skills; Prerequisite (prior standard by code + gist + 1 sentence on prior knowledge assumed)
3. **Vocabulary & anticipated challenges** — 2–3 Tier 2 target words with definitions and text context; 3 misconceptions specific to this text and task, drawn from the KG or training knowledge, each formatted: *What students do* / *Why it happens* / *Teacher move*
4. **Lesson sequence**: phases per the grade band above; in every phase where students work (reading, word work, writing, sorting), 3+ look-fors, each naming the specific student behavior, why it matters for the standard, and what the teacher does in response; in every discussion phase, specific text-dependent prompts (not generic)
5. **If you adapt this lesson** — last section, after the exit ticket: the 2–3 parts the lesson
   depends on, each named as the part itself (a noun phrase) with a brief reason grounded in the
   research (Science of Reading for K–2 phonics; text complexity for 3–12), including the lesson's
   central representation or routine and its one-sentence why.

→ **Section structure complete. Proceed to the draft (when the teacher chose one) or Step 5.**

## Exit ticket guidance

The exit ticket is the last phase in Lesson Sequence (`from_shared:exit_ticket` under its phase header). One item targeting the hardest inference or application the standard requires:
- **K–2 phonics**: word-reading + word-spelling
- **K–2 comprehension**: oral or simple written check
- **3–12**: text-dependent question requiring evidence; 6–12 may instead use a return-to-the-Launch-quick-write self-assessment

Three sort buckets (Got it / Almost there / Needs re-teaching).
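
The format rules above can be sketched as a lookup. The function name, the band labels, and the "A"/"B" argument (mirroring Lesson Types A and B) are assumptions for illustration.

```python
SORT_BUCKETS = ("Got it", "Almost there", "Needs re-teaching")


def exit_ticket_options(band, lesson_type=None):
    """List the allowed exit-ticket formats (hypothetical helper)."""
    if band == "K-2":
        if lesson_type == "A":
            return ["word-reading + word-spelling"]
        if lesson_type == "B":
            return ["oral or simple written check"]
        raise ValueError("K-2 needs lesson type A or B")
    options = ["text-dependent question requiring evidence"]
    if band in ("6-8", "9-12"):
        # The alternative format is open to grades 6-12 only.
        options.append("Launch quick-write self-assessment")
    return options
```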

---

## Writing lesson.json — ELA mapping

*Every path writes this mapping into `lesson.json` (5a). Beyond that, the mapping decides content
and which page carries it, never layout.*

When you reach Step 5 (Output) in SKILL.md, register ELA content in `shared` and compose
`documents[]` like this:

- `shared.subject`: `"ELA"`.
- `shared.standard_code` / `shared.standard_text`: the CCSS-ELA standard, verbatim
- The anchor text or shared writing prompt as `shared.anchor_task`:
  `{teacher: <how to introduce/read it aloud>, student: <the task as the student reads it,
  or null when the launch is purely oral>}`.
- The anchor text itself (if reproduced) as its own key — e.g. `shared.passage`:
  `{type: "source_card", title, author, excerpt}`. If the text is teacher-supplied or
  copyrighted, don't reproduce it — the lesson plan names it (title, author, where it lives)
  in Materials and the phase that uses it.
- Each text-dependent question / writing task as `shared.q1`..`qN`:
  `{student: <prompt>, teacher?: <what a strong answer cites>}`.
- `shared.exit_ticket`: `{student: <prompt>, teacher?: <collection note>}`. The sort
  criteria are a `cards` block you place in the lesson plan after pulling the exit
  ticket (see `example_lesson.json`).
- `shared.vocabulary`, `shared.misconceptions`, `shared.look_fors` as in the
  `references/lesson-json.md` schema.
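
A minimal sketch of a `shared` block built from the mapping above. The key names come from this file; `build_shared`, the sample prompts, and the standard code are hypothetical, the bracketed strings are placeholders, and `vocabulary`, `misconceptions`, and `look_fors` are left out because their schema lives in `references/lesson-json.md`.

```python
import json


def build_shared(code, text, anchor_task, questions, exit_ticket, passage=None):
    """Assemble the ELA part of `shared` (hypothetical helper)."""
    shared = {
        "subject": "ELA",
        "standard_code": code,
        "standard_text": text,
        "anchor_task": anchor_task,
    }
    # Pass passage=None for teacher-supplied or copyrighted text.
    if passage is not None:
        shared["passage"] = {"type": "source_card", **passage}
    for k, question in enumerate(questions, start=1):
        shared[f"q{k}"] = question
    shared["exit_ticket"] = exit_ticket
    return shared


shared = build_shared(
    code="RI.8.6",  # illustrative choice of standard
    text="<standard text, verbatim>",
    anchor_task={"teacher": "Read the speech aloud once.", "student": None},  # oral launch
    questions=[{"student": "What is the speaker's claim?", "teacher": "<what to cite>"}],
    exit_ticket={"student": "Which line best supports the claim, and why?"},
    passage={"title": "Ain't I a Woman?", "author": "Sojourner Truth", "excerpt": "<excerpt>"},
)
as_json = json.dumps(shared, indent=2)  # None is written as null
```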

**Which documents to emit.** A K–2 phonemic-awareness or oral-language lesson (`RF.*.2`,
`RF.*.3` phonics warm-ups, listening comprehension) often has **no `student_materials`
document**: students hold response cards or nothing. Say so in the lesson plan's Materials
line and in your message to the teacher. For 3–12 reading/writing lessons, emit
`student_materials`; if the anchor text is reproduced, also emit a `source_packet` document
containing just `from_shared:passage`.
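
A sketch of that decision, covering only the two conditional documents. The function name and flags are hypothetical; a K–2 lesson emits a student page only when students hold a printed page.

```python
def optional_documents(band, passage_reproduced, holds_printed_page=True):
    """Return the conditional documents to emit (hypothetical helper)."""
    if band == "K-2":
        # student_materials only when students hold a printed page.
        return ["student_materials"] if holds_printed_page else []
    docs = ["student_materials"]
    if passage_reproduced:
        docs.append("source_packet")  # holds only from_shared:passage
    return docs


print(optional_documents("6-8", passage_reproduced=True))
# ['student_materials', 'source_packet']
```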

**Student page layout** (when emitted) — start from this and adapt:

```
sections:
  "Before you read"        from_shared:anchor_task ; answer_box if a written prediction
  "Text"                   from_shared:passage   (omit when the text isn't reproduced)
  "Read and respond"       for each question k:
                             group[ {type: from_shared, key: qk, label: "k"},
                                    answer_box ]
                           page_break
  "<exit heading, kid-facing>"     group[ from_shared:exit_ticket, answer_box ]
```
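
One way to expand that layout into concrete blocks. The block types come from the layout; the function name and the `heading` / `blocks` field names are assumptions to verify against `references/lesson-json.md`.

```python
import re


def student_sections(shared, exit_heading, written_prediction=False):
    """Expand the layout into section dicts ("heading"/"blocks" are assumed names)."""
    def pull(key, **extra):
        return {"type": "from_shared", "key": key, **extra}

    def with_box(block):
        # Group a prompt with its answer box.
        return {"type": "group", "blocks": [block, {"type": "answer_box"}]}

    before = [pull("anchor_task")]
    if written_prediction:
        before.append({"type": "answer_box"})
    sections = [{"heading": "Before you read", "blocks": before}]

    if "passage" in shared:  # omitted when the text isn't reproduced
        sections.append({"heading": "Text", "blocks": [pull("passage")]})

    # Sort numerically so q10 follows q9 rather than q1.
    numbers = sorted(int(k[1:]) for k in shared if re.fullmatch(r"q\d+", k))
    respond = [with_box(pull(f"q{n}", label=str(n))) for n in numbers]
    respond.append({"type": "page_break"})
    sections.append({"heading": "Read and respond", "blocks": respond})

    sections.append({"heading": exit_heading, "blocks": [with_box(pull("exit_ticket"))]})
    return sections
```

The single page break after the last question puts the exit ticket on its own page.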

**Observation template layout** matches the math layout in `references/math.md`.

---

Copyright 2026 Anthropic, PBC · Copyright 2026 Learning Commons · SPDX-License-Identifier: Apache-2.0
