# Learning Commons Knowledge Graph — call sequences

Used by `k12-lesson-plan-creation` Step 2 **only when the Learning Commons Knowledge Graph (KG) tools are available**.
If they are not, skip this file entirely (SKILL.md Step 2 has the fallback).
The first section covers standard lookup for all subjects; each section after it is the call
sequence for one subject. Calling the KG when connected is mandatory; not calling it is a critical failure.

## Resolving the standard (all subjects)

Resolve the standard with `find_standard_statement`, passing `academicSubject` and `jurisdiction` (the U.S. state) when they're known:

- **A code is provided** (named in the source lesson or by the teacher): search by code with `find_standard_statement(code=<code>, academicSubject="<subject>")`. A code search matches both the code itself and everything beneath it (prefix match): a leaf like `3.NF.A.1` returns just that standard, while a parent like `2.OA` returns `2.OA` plus all `2.OA.*`. **If it returns nothing**, the code's format probably doesn't match the graph's. Fall back to keyword search (below): its results carry real `code` values that reveal the correct format, so you can retry the code search with a corrected code.
- **No code is provided**: start with keyword search, `find_standard_statement(keywords=["<word or phrase>", "<word or phrase>", …], academicSubject="<subject>")`. `keywords` is a **list** of topic words/phrases; a standard matches if ANY of them appears in its description. Pick the best-matching standard from the returned `standards` array. Its `code` can seed a follow-up code search for related standards (e.g. search its parent prefix to pull the whole family).
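
The two matching rules above can be modeled locally to predict what a search should return. This is a minimal sketch, not the graph's implementation: the function names are hypothetical.

```python
def matches_code(query: str, code: str) -> bool:
    """Hypothetical model of a code search: the code itself or anything beneath it."""
    # A parent like "2.OA" matches "2.OA" plus all "2.OA.*".
    return code == query or code.startswith(query + ".")


def matches_keywords(keywords: list[str], description: str) -> bool:
    """Hypothetical model of a keyword search: ANY keyword in the description is a hit."""
    return any(keyword in description for keyword in keywords)
```

Because any single keyword is enough for a hit, adding keywords widens the result set rather than narrowing it.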

When a returned standard has children, they come back in its `subStandards` array. Use whichever is most relevant to the user's request: the standard itself or one of its sub-standards.

**Cap at 3 search attempts total.** Results from the wrong grade band or course count as
a miss: a high-school US History request answered with elementary codes means the search
terms missed, so spend the remaining attempts on different keywords (the course name,
the era, the standard family) rather than falling back early. If 3 calls to
`find_standard_statement` yield no usable standard, stop searching. Proceed with the
best-matching standard from training knowledge for the grade and topic, and add the
partial-coverage footer to the lesson plan. Never call `find_curriculum_lessons` to locate a standard.
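
A minimal sketch of the capped search loop, assuming `search` wraps `find_standard_statement` and returns a dict with a `standards` list. `resolve_standard`, `keyword_sets`, `is_usable` (the grade-band and course check), and `pick_best` (the best-match choice) are hypothetical names, and the optional retry with a corrected code is left out for brevity.

```python
MAX_ATTEMPTS = 3


def resolve_standard(search, subject, code, keyword_sets, is_usable, pick_best, jurisdiction=None):
    """Hypothetical helper: return the best-matching usable standard, or None after the cap."""
    common = {"academicSubject": subject}
    if jurisdiction:
        common["jurisdiction"] = jurisdiction

    # Try the code first when one was provided, then each keyword list in turn.
    queries = [{"code": code}] if code else []
    queries += [{"keywords": keywords} for keywords in keyword_sets]

    for query in queries[:MAX_ATTEMPTS]:
        result = search(**query, **common)
        # Pick the best-matching standard from the returned "standards" array.
        usable = [s for s in result.get("standards", []) if is_usable(s)]
        if usable:
            return pick_best(usable)
        # Empty or wrong-band results fall through and use up one attempt.

    # None means: use training knowledge and add the partial-coverage footer.
    return None
```

Empty results and wrong-band results take the same path, so both count against the cap.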

From the chosen standard, extract: the verbatim statement text, its `code`, and `caseIdentifierUUID` (store — required for all subsequent calls). When the statement has lettered sub-parts, the verbatim quote is the sub-part(s) this lesson targets, with the parent named by code.

## Mathematics

Call BEFORE drafting. Not calling when connected is a critical failure. Make all calls, extract only what is specified below, then proceed directly to Step 3 — KG findings surface in chat only through the draft's one-line standard read-back, never as a results summary.

The only cross-call data dependencies are the standard's `caseIdentifierUUID` (used by steps 2–5) and the `lessonIdentifier` that `find_curriculum_lessons` returns (used by `find_materials_for_lesson`). So resolve the standard first, then issue the step 2–4 calls and `find_curriculum_lessons` as one parallel batch (each with its full parameters as specified below), then fetch materials.
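
That ordering can be sketched with `asyncio`, starting from an already resolved UUID. `call` (an async tool dispatcher) and `pick_lesson` are hypothetical; passing every parameter by keyword and skipping materials when no lesson is found are assumptions.

```python
import asyncio


async def math_kg_phase(call, uuid, pick_lesson):
    """Hypothetical driver: one parallel batch, then the dependent materials call."""
    # These four calls depend only on the UUID, so they run concurrently.
    prerequisite, components, misconceptions, lessons = await asyncio.gather(
        call("find_standards_progression_from_standard",
             caseIdentifierUUID=uuid, direction="backward"),
        call("find_learning_components_from_standard", caseIdentifierUUID=uuid),
        call("find_misconceptions_for_standard",
             caseIdentifierUUID=uuid, subject="Mathematics"),
        call("find_curriculum_lessons",
             caseIdentifierUUID=uuid, author="Illustrative Mathematics"),
    )

    # Materials need a lessonIdentifier, so this call waits for the batch.
    lesson = pick_lesson(lessons)
    materials = None  # assumption: no lesson means no materials call
    if lesson is not None:
        materials = await call(
            "find_materials_for_lesson",
            lessonIdentifier=lesson["lessonIdentifier"],
            materialSource=["lesson", "activity"],
        )

    return {
        "prerequisite": prerequisite,
        "components": components,
        "misconceptions": misconceptions,
        "materials": materials,
    }
```

`asyncio.gather` returns results in argument order regardless of which call finishes first, so the unpacking stays stable.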

**Available tools:** `find_standard_statement`, `find_standards_progression_from_standard`, `find_misconceptions_for_standard`, `find_learning_components_from_standard`, `list_standards_for_mathematical_practice`, `find_curriculum_lessons`, `find_materials_for_lesson`.

1. **Standard**: Resolve the standard per *Resolving the standard* above with `academicSubject="Mathematics"`. Use the verbatim statement text exactly as written in the lesson plan's standard callout.

2. **Prerequisite**: Call `find_standards_progression_from_standard(caseIdentifierUUID, direction="backward")` → extract: the single primary prerequisite standard, verbatim. Use it in the LEARNING GOAL section. This is non-negotiable: not naming the prerequisite standard is a critical failure.

3. **Learning components**: Call `find_learning_components_from_standard(caseIdentifierUUID)` → extract: up to 5 sub-skill descriptions (unknown positions, problem types). Use directly as SWBAT bullets and as look-for row labels in the observation template. Discard the rest.

4. **Misconceptions**: Call `find_misconceptions_for_standard(caseIdentifierUUID, subject="Mathematics")` → extract: the 3 most relevant misconceptions. For each, keep only the student behavior and the teacher move, rewritten in your own words. If the call returns no results, draft 3 from training knowledge.

5. **Lesson materials**: Call `find_curriculum_lessons(caseIdentifierUUID=<uuid from step 1>, author="Illustrative Mathematics")` → select the single most relevant lesson (grade-level match first). Call `find_materials_for_lesson(lessonIdentifier, materialSource=["lesson", "activity"])` for the lesson overview and activity materials in one call → extract: (a) activity names and sequence, (b) problem types and unknown positions addressed, (c) any explicit discourse moves. Discard full activity narratives and student-facing text — these must not be reproduced verbatim.

6. **SMPs** (Standards for Mathematical Practice): Choose 2–3 from training knowledge. No KG call needed.
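
The limits in steps 3 and 4 amount to a trimming pass. A minimal sketch, assuming both lists are already ranked most relevant first; the function name and every dict key are hypothetical, and rewriting the kept text in your own words still happens afterward.

```python
def trim_math_results(components: list[str], misconceptions: list[dict]) -> dict:
    """Hypothetical helper: keep only what steps 3 and 4 allow, discard the rest."""
    # Assumption: inputs are sorted by relevance, best first.
    kept_components = components[:5]
    # Hypothetical keys: only these two fields survive for each misconception.
    kept_misconceptions = [
        {"student_behavior": m["student_behavior"], "teacher_move": m["teacher_move"]}
        for m in misconceptions[:3]
    ]
    return {
        "swbat_bullets": kept_components,
        "look_for_labels": list(kept_components),  # same sub-skills, second use
        "misconceptions": kept_misconceptions,
        # True when the KG returned none and 3 must come from training knowledge.
        "draft_misconceptions": not kept_misconceptions,
    }
```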

**Curriculum-terminology check (if the teacher has not confirmed using Illustrative Mathematics, IM):** Before proceeding, scan your working notes and verify they contain zero mentions of "Illustrative Mathematics," "IM," any MLR name (MLR 1–8), "Compare and Connect," "Stronger and Clearer Each Time," or any IM lesson/activity title. Remove any you find: a teacher who has not confirmed IM must not receive IM-specific terminology in the lesson or in chat (the same rule as SKILL.md's Copyright guardrail).
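
A rough version of that scan, assuming plain string and regex matching is enough to surface candidates. `find_im_terms` and `extra_terms` are hypothetical; `extra_terms` is where the remaining MLR names and the lesson/activity titles seen in step 5 would go.

```python
import re

FIXED_PHRASES = (
    "Illustrative Mathematics",
    "Compare and Connect",
    "Stronger and Clearer Each Time",
)


def find_im_terms(notes: str, extra_terms=()) -> list[str]:
    """Hypothetical helper: return every IM-specific term found in the notes."""
    hits = []
    # Phrases and titles are matched literally, ignoring case.
    for phrase in (*FIXED_PHRASES, *extra_terms):
        hits += re.findall(re.escape(phrase), notes, flags=re.IGNORECASE)
    # Assumption: the abbreviation is uppercase; word boundaries skip words like "SIMPLE".
    hits += re.findall(r"\bIM\b", notes)
    # Numbered routines, with or without a space ("MLR 7", "MLR7").
    hits += re.findall(r"\bMLR\s*[1-8]\b", notes)
    return hits
```

The check passes only when the returned list is empty.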

**If KG not connected:** draft from best knowledge; add footer: *"Generated without the Learning Commons Knowledge Graph. Standards and misconceptions reflect general best practice."*

→ **KG phase complete. Proceed immediately to Step 3.**

---

## ELA

Call BEFORE drafting. Not calling when connected is a critical failure. Make all calls in sequence, extract only what is specified, then proceed directly to Step 3 — KG findings surface in chat only through the draft's one-line standard read-back, never as a results summary.

**Available tools:** `find_standard_statement`, `find_learning_components_from_standard`.

1. **Standard**: Resolve the standard per *Resolving the standard* above with `academicSubject="English Language Arts"` (codes look like `RL.4.3`, `RI.6.6`, `RF.1.2b`, `W.8.1`, `L.5.4`). Use the verbatim statement text exactly as written in Section 1.

2. **Learning components**: Call `find_learning_components_from_standard(caseIdentifierUUID)` → extract: up to 5 sub-skill descriptions if available. Use directly as SWBAT bullets in Section 2. Discard the rest.

3. **Text complexity check**: If an anchor text is identified (by the teacher or the KG), note whether its Lexile measure falls within the CCSS range for the lesson's grade band. Flag the text if it falls outside that range.
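
The text complexity check in step 3 is a range lookup. In this sketch, `check_lexile` is a hypothetical name, and the ranges are assumed from the CCSS Appendix A supplement on text complexity, so verify them against that source before relying on them.

```python
# Assumption: ranges follow the CCSS Appendix A supplement; verify before use.
LEXILE_BANDS = [
    (range(2, 4), 420, 820),      # grades 2-3
    (range(4, 6), 740, 1010),     # grades 4-5
    (range(6, 9), 925, 1185),     # grades 6-8
    (range(9, 11), 1050, 1335),   # grades 9-10
    (range(11, 13), 1185, 1385),  # grades 11-12
]


def check_lexile(grade: int, lexile: int) -> str:
    """Hypothetical helper: place an anchor text relative to its grade band."""
    for grades, low, high in LEXILE_BANDS:
        if grade in grades:
            if lexile < low:
                return "below band"
            if lexile > high:
                return "above band"
            return "in band"
    # Grades outside the table (e.g. K-1) have no range to compare against.
    return "no band"
```

Adjacent ranges overlap, so one text can be in band for two neighboring grade bands.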

**If KG not connected:** draft from best knowledge; add footer: *"Generated without the Learning Commons Knowledge Graph. Standards and misconceptions reflect general best practice."*

→ **KG phase complete. Proceed immediately to Step 3.**

---

## Science

Call BEFORE drafting. Not calling when connected is a critical failure. Make all calls in sequence, extract only what is specified, then proceed directly to Step 3 — KG findings surface in chat only through the draft's one-line standard read-back, never as a results summary.

**Available tools:** `find_standard_statement`, `find_curriculum_lessons`, `find_materials_for_lesson`.

Note: `find_learning_components_from_standard` and `find_standards_progression_from_standard` do **not** return data for science standards — do not call them.

1. **Standard**: Resolve the standard per *Resolving the standard* above with `academicSubject="Science"` (the code is an NGSS Performance Expectation, e.g. `MS-LS2-3`, `3-LS1-1`, `HS-PS1-1`). Use the verbatim statement text exactly as written in Section 1.

2. **OpenSciEd unit and lesson**: Call `find_curriculum_lessons(caseIdentifierUUID=<uuid from step 1>, author="OpenSciEd")` → select the single most relevant lesson (grade-level match first, then closest topic match). Call `find_materials_for_lesson(lessonIdentifier, materialSource=["activity"])` → extract: (a) unit anchoring phenomenon; (b) unit driving question; (c) this lesson's investigative phenomenon or question; (d) this lesson's position in the unit storyline; (e) which science and engineering practices (SEPs) and crosscutting concepts (CCCs) are foregrounded; (f) any specific routines or activity structures used. **Do NOT reproduce OpenSciEd student-facing text, investigation prompts, or discussion questions verbatim; rewrite them as original content.**

**If KG not connected:** draft from best knowledge; add footer: *"Generated without the Learning Commons Knowledge Graph. Standards and OpenSciEd alignment reflect general best practice."*

→ **KG phase complete. Proceed immediately to Step 3.**

---

## Social Studies

Use the KG to find the authoritative standard statement for this topic and grade band. This grounds the lesson in the actual standard rather than a paraphrase.

1. **Standard**: Resolve the standard per *Resolving the standard* above with `academicSubject="Social Studies"` and `jurisdiction="<state>"` (required — Social Studies standards live only under the state, never `Multi-State`). Use the verbatim statement text in the lesson plan header under `**Standard:**`, and let it anchor the compelling question and formative task.

**If no standard is found:** align the lesson to the most relevant state-specific standard from training knowledge, and note briefly: *"Standard lookup not available for [state/code]."* Do not halt generation.
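
The jurisdiction rule and the fallback note can be sketched together for the last of the 3 search attempts, assuming `search` wraps `find_standard_statement`. `social_studies_lookup` and `pick_best` (the best-match choice) are hypothetical names.

```python
def social_studies_lookup(search, state, pick_best, code=None, keywords=None):
    """Hypothetical helper: return (standard, note), where exactly one is None."""
    # Social Studies standards live only under a state, so the state is required.
    if not state or state == "Multi-State":
        raise ValueError("Social Studies lookup needs a specific state")

    query = {"code": code} if code else {"keywords": keywords or []}
    result = search(academicSubject="Social Studies", jurisdiction=state, **query)

    standards = result.get("standards", [])
    if standards:
        return pick_best(standards), None  # pick the best-matching standard

    # A miss on the last attempt produces a note instead of an error, so generation continues.
    return None, "Standard lookup not available for [state/code]."
```

The exception covers only a missing state, which has to be known before the call can be made; an empty result never raises.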

→ **KG phase complete. Proceed immediately to Step 3.**

---

Copyright 2026 Anthropic, PBC · Copyright 2026 Learning Commons · SPDX-License-Identifier: Apache-2.0
