# `lesson.json` — the lesson's common baseline (every path)

Written at Step 5a on EVERY path, before any document exists. It fixes WHAT the package contains:
the document set; every task, support, answer space, vocabulary item, look-for and teacher note; and
the exact wording of anything that appears in more than one document. That way the lesson plan,
student materials and observation template cannot disagree, whichever way they are made. The Word
path renders it block by block; on the other paths, Claude Docs and Design pages are made from it.

Its block types are a content inventory, not a layout: an `answer_box` means "room to write here", a
`callout` "this is a task / a note / a support / the standard", a `fill_table` "students fill in a
grid", a `number_line` "a number line", `cards` "parallel items", a `group` "these stay together",
and a `page_break` "a new page starts". On the canvas, render each block however best serves the
page; whatever this file says the renderer does by itself (sizing answer boxes, ruling lines) is
yours to do there. The content rules in `references/output.md` and the subject file's "Writing
lesson.json" mapping apply in full.

## What the file holds

The JSON holds a `shared` block (content registered once) and a `documents[]` array (each document
authored as free-form `sections` of `blocks`). You compose every page directly in `documents[]`: the
lesson plan, the student materials, the observation template, and any others the lesson needs (e.g.
a source packet). Anything that appears on more than one page is registered once in `shared` under a
key you choose and pulled into each document with `{"type": "from_shared", "key": …}`, so the pages
cannot drift apart.

A section's `heading` is its title; a block's `label` is a short lead-in. A label that repeats its
section's heading says the same words twice, so put the task's name in one of them, not both. Never
re-type lesson content into a document from memory: every document is made from this file, and
every later content change goes into it first (SKILL.md 5d). `references/example_lesson.json` is a
filled-in worked example.
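
A minimal sketch of register-once, pull-twice. The key `p1`, the task text, the headings and the
`pulled` lookup are made up for illustration, and the identity fields, `eyebrow` and `title` are
left out to keep the fragment short.

```python
import json

# Hypothetical fragment: "p1", the task text and the headings are invented.
# Identity fields, eyebrow and title are omitted for brevity.
lesson = json.loads("""
{
  "shared": {
    "p1": "Maya has 12 stickers and gives away 5. How many are left?"
  },
  "documents": [
    {"id": "lesson_plan", "audience": "teacher",
     "sections": [{"heading": "Launch",
                   "blocks": [{"type": "from_shared", "key": "p1"}]}]},
    {"id": "student_materials", "audience": "student",
     "sections": [{"heading": "Sticker problem",
                   "blocks": [{"type": "from_shared", "key": "p1"},
                              {"type": "answer_box"}]}]}
  ]
}
""")

# For each document, look up the value behind every top-level from_shared block.
pulled = {
    doc["id"]: [
        lesson["shared"][block["key"]]
        for section in doc["sections"]
        for block in section["blocks"]
        if block["type"] == "from_shared"
    ]
    for doc in lesson["documents"]
}
```

The wording lives only in `shared.p1`, so changing a number there changes it on both pages. The
task's name sits in the student section's `heading`, so the block carries no `label`.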

## Write the complete `lesson.json` (same turn)

Write ONE `lesson.json` with two top-level keys: `shared` and `documents` (in the working folder; on
the Word path the render command copies it beside the documents).

**`shared` is a content registry.** It always carries the lesson identity: `grade`, `subject`,
`duration`, `standard_code`, `standard_text` (and `curriculum`, `prerequisite_standard`, `smps[]`
when applicable). Beyond that, register any content that appears on more than one page under a key
you choose: a problem as `p1`, a source as `stamp_act_petition`, a data set as `prices_table`. A
key's value can be a string, a single block, a list of blocks, or a faceted object
`{teacher: …, student: …, stimulus: [blocks]}`. A faceted object renders differently by audience:

- On a **student** page, the `student` facet renders first, then any `stimulus` blocks (the task,
  then what it works on), and nothing else. A `student` of `null` means nothing prints there, which
  is how oral or teacher-led tasks stay off the worksheet.
- On a **teacher** page, any `stimulus` blocks render first, then the teacher facet as plain script,
  then the student facet as one "Students see" line, so the teacher reads their own script and the
  exact prompt students will work from.

A teacher facet written as a list of strings renders one move per line, the glanceable form for any
script with more than two moves. Since the student text prints right beside it, the script points to
that text ("read the story in the box aloud") rather than quoting it again. Apart from `standard`
(which assembles `standard_code` + `standard_text` into the target-standard callout), key names
carry no special rendering: a vocabulary list, a misconceptions table or an exit-ticket sort is a
block you compose yourself (see `references/example_lesson.json` for the patterns).
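
The facet order can be sketched as a small function. This illustrates the ordering rule and is not
the renderer's code: `facet_order`, the part names and both sample values are hypothetical, and it
assumes a `null` student facet also keeps the `stimulus` off the student page.

```python
def facet_order(value, audience):
    """Hypothetical helper: (part, content) pairs in the order a page shows them."""
    stimulus = [("stimulus", block) for block in value.get("stimulus", [])]
    student = value["student"]

    if audience == "student":
        # Assumption: "nothing prints there" covers the stimulus as well.
        if student is None:
            return []
        return [("student", student)] + stimulus

    # Teacher page: a list of strings becomes one move per line.
    teacher = value["teacher"]
    moves = teacher if isinstance(teacher, list) else [teacher]
    parts = stimulus + [("teacher", move) for move in moves]
    if student is not None:
        parts.append(("students_see", student))
    return parts


# Invented sample content: a printed task with a data table.
p2 = {
    "teacher": [
        "Display the price table.",
        "Read the question aloud.",
        "Give two minutes of quiet think time.",
    ],
    "student": "Which pack costs less per pencil? Show how you know.",
    "stimulus": [{"type": "data_table",
                  "headers": ["Pencils", "Price"],
                  "rows": [["2", "$1.00"], ["5", "$2.00"]]}],
}

# Invented sample content: an oral task (JSON null is None in Python).
warm_up = {"teacher": "Count by fives together, out loud.", "student": None}

student_view = [part for part, _ in facet_order(p2, "student")]
teacher_view = [part for part, _ in facet_order(p2, "teacher")]
```

`p2` puts the question above the table for students and the table above the script for the teacher;
`warm_up` appears on the teacher page only.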

**`documents[]` is where you compose each page.** Each entry is one complete document:
`{id, audience: teacher|student, eyebrow, title, meta?, theme?, orientation?, sections[{heading, blocks[]}]}`.
Include at minimum:

- `id: "lesson_plan"` (`audience: "teacher"`) — the subject file's section structure.
- `id: "observation_template"` (`audience: "teacher"`) — how-to-use, look-fors,
  misconceptions, a `fill_table` for student notes, and the exit-ticket sort.
- `id: "student_materials"` (`audience: "student"`) — **only when students hold a printed
  page.** A K-2 phonics or oral lesson may have none; a source-heavy lesson may have this AND
  a separate `id: "source_packet"`. The subject file's *Student page layout* gives the
  default skeleton; adapt it to the lesson. If the teacher asked for leveled/tiered student
  materials, label them Group A / B / C (A = below, B = at, C = above grade level) — level
  wording stays in the teacher-facing documents.
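
One way to self-check the document set, as a sketch. `document_set_problems` and the
`LEVEL_WORDING` phrases are assumptions for illustration; the ids and audiences come from the list
above.

```python
import json

REQUIRED = {"lesson_plan": "teacher", "observation_template": "teacher"}
OPTIONAL = {"student_materials": "student"}  # only when students hold a printed page

# Assumed phrase list; a real lesson may word levels in other ways.
LEVEL_WORDING = ("below grade", "at grade", "above grade")


def document_set_problems(documents):
    """Hypothetical check: missing ids, wrong audiences, level wording on student pages."""
    audience = {doc["id"]: doc["audience"] for doc in documents}
    problems = [f"missing {doc_id}" for doc_id in REQUIRED if doc_id not in audience]

    # Only ids that are present can have the wrong audience.
    for doc_id, expected in {**REQUIRED, **OPTIONAL}.items():
        if audience.get(doc_id, expected) != expected:
            problems.append(f"{doc_id} should have audience {expected}")

    # Search each student document's serialized text for level wording.
    for doc in documents:
        text = json.dumps(doc).lower()
        if doc["audience"] == "student" and any(p in text for p in LEVEL_WORDING):
            problems.append(f"level wording in {doc['id']}")
    return problems


# An oral phonics lesson: no student page, and that is allowed.
oral_lesson = [
    {"id": "lesson_plan", "audience": "teacher", "sections": []},
    {"id": "observation_template", "audience": "teacher", "sections": []},
]

# A tiered student page that names the level instead of "Group A".
leaky = oral_lesson + [{
    "id": "student_materials", "audience": "student",
    "sections": [{"heading": "Below grade level", "blocks": []}],
}]
```

The check reads only inline text, so `student` facets in `shared` need the same look.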

Inside any document, pull registered content with `{"type": "from_shared", "key": "…"}` —
the same key on two pages renders the same content (faceted by audience). Adding
`"label": "1"` to a `from_shared` block renders the pulled text as a numbered item on one
line. Within a single document, pull each key once (a reference table, an exit-ticket
protocol, a word list appears in one section only). Content that appears on only one page
can be written inline.
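
A sketch of the pull-each-key-once rule. `walk`, `key_problems` and the sample keys are
hypothetical; it assumes blocks nest only through `group` (`blocks`) and `columns` (`left`,
`right`), and it does not look inside `shared` values.

```python
from collections import Counter


def walk(blocks):
    """Hypothetical helper: yield every block, including nested ones."""
    for block in blocks:
        yield block
        # Assumption: only group and columns hold child blocks.
        for field in ("blocks", "left", "right"):
            yield from walk(block.get(field, []))


def key_problems(document, shared):
    """Return (keys pulled more than once, keys never registered)."""
    counts = Counter(
        block["key"]
        for section in document["sections"]
        for block in walk(section["blocks"])
        if block["type"] == "from_shared"
    )
    repeated = sorted(key for key, n in counts.items() if n > 1)
    # "standard" is assembled from the identity fields, so it needs no entry.
    unknown = sorted(key for key in counts if key not in shared and key != "standard")
    return repeated, unknown


# Invented content: p1 is pulled twice and p3 was never registered.
shared = {"p1": "Solve 12 - 5.", "p2": "Solve 14 - 6."}
worksheet = {"sections": [
    {"heading": "Practice", "blocks": [
        {"type": "group", "blocks": [
            {"type": "from_shared", "key": "p1", "label": "1"},  # numbered item
            {"type": "answer_box"},
        ]},
        {"type": "from_shared", "key": "p2", "label": "2"},
    ]},
    {"heading": "Exit ticket", "blocks": [
        {"type": "from_shared", "key": "p1"},
        {"type": "from_shared", "key": "p3"},
    ]},
]}

repeated, unknown = key_problems(worksheet, shared)
```

The count is per document: the same key in two different documents is the intended use.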

**Schema** — sufficient on its own; do not read any other file for the schema:

```
shared:
  grade, subject, duration, standard_code, standard_text          (required identity)
  curriculum?, prerequisite_standard?, smps[]?
  <any key you choose>: string
                      | block | block[]
                      | {teacher: …, student: … or null, stimulus?: block[]}
  (only `standard` is special — it assembles standard_code+standard_text)
documents[]: {id, audience: teacher|student, eyebrow, title, meta?, theme?, orientation?: landscape,
              sections[]: {heading, color?, blocks[]}}
block types:
  {type: from_shared, key, label?}
  {type: paragraph, text} | {type: labeled, label, text}
  {type: callout, kind: special|student-task|teacher-note|student-note, label, text}
  {type: h2|h3, text} | {type: list, label?, ordered?, items[]}
  {type: phase_header, name, minutes} | {type: cards, items[{title, text}]}
  {type: table|data_table, headers[]?, rows[[]], display?: large}
  {type: fill_table, headers[], blank_rows: int | rows: int or [[]], row_height_pt?}
  {type: number_line, min, max, ticks?, marks[]?}
  {type: source_card, title, author?, date?, origin?, excerpt}
  {type: answer_box, height_pt?, ruled?} | {type: page_break}
  {type: group, blocks[]} | {type: columns, left[], right[]}
```

A document may carry `"orientation": "landscape"` for a wide handout (absent = portrait). Design
pages are laid out in that orientation; the Word renderer ignores it.
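
A sketch of the schema filled in for one landscape handout. The standard code and text are
placeholders, all lesson content is invented, and writing `duration` as a number of minutes is an
assumption; a real file also carries the lesson plan and observation template.

```python
import json

# Placeholder standard and invented content; duration in minutes is an assumption.
lesson = json.loads("""
{
  "shared": {
    "grade": "3", "subject": "math", "duration": 45,
    "standard_code": "PLACEHOLDER.CODE",
    "standard_text": "Placeholder for the verbatim standard.",
    "p1": {"teacher": "Watch for unequal parts.",
           "student": "Split the line into fourths. Mark 3/4."}
  },
  "documents": [
    {"id": "student_materials", "audience": "student",
     "eyebrow": "Grade 3 Math", "title": "Fractions on a line",
     "orientation": "landscape",
     "sections": [
       {"heading": "Try it",
        "blocks": [
          {"type": "group", "blocks": [
            {"type": "from_shared", "key": "p1"},
            {"type": "number_line", "min": 0, "max": 1, "ticks": 0}
          ]}
        ]}
     ]}
  ]
}
""")

# The five identity fields the schema marks as required.
IDENTITY = ("grade", "subject", "duration", "standard_code", "standard_text")
missing = [field for field in IDENTITY if field not in lesson["shared"]]

# An absent orientation means portrait.
orientations = {d["id"]: d.get("orientation", "portrait") for d in lesson["documents"]}
```

The `group` keeps the prompt with its number line, and the line is the answer surface, so no
`answer_box` follows it.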

`references/example_lesson.json` is a filled-in worked example. Keep writing tight; no emoji in JSON
content (what a canvas page adds around it is the canvas's business). The brevity rules in
`references/output.md` are hard requirements for every text field.

**Which block when** — pick by what the content *is*, not how it should look:

| Block | Use it for |
|---|---|
| `callout` `kind: special` | The one anchoring fact per artifact — the target standard. Typically once. |
| `callout` `kind: student-task` | Any task students do: anchor task, exit ticket prompt, a practice problem shown in the plan. |
| `callout` `kind: teacher-note` | An aside the teacher reads but does not say aloud: "don't resolve yet", conferring moves, a watch-for. |
| `list` `ordered: true` | A numbered sequence — the problem set, procedure steps. Unordered otherwise. |
| `list` with `label` | A titled enumeration — several discrete items under one label. |
| `h2` / `phase_header` | `h2` titles a sub-section inside a section. The lesson-sequence phases use `phase_header` instead, which renders as h2 with minutes; the `minutes` across all phase headers should sum to `shared.duration`. |
| `h3` | A title above one block (a table, a list group, the look-fors). |
| `cards` | 2–4 parallel items of roughly equal length — exit-ticket sort buckets, tier summaries. Never for long or unbalanced items; use a `list` for those. |
| `table` (no `headers`) | Term/definition pairs, label/value reference rows. |
| `table` / `data_table` with `headers` | Real tabular data with column labels (misconceptions, scaffolds, the data set students analyze). `display: "large"` renders cells in big centered type — a word grid young students point to and read. |
| `fill_table` | An organizer students write into: observation log, comparison grid, evidence collector. `blank_rows` (or `rows` as a count) gives blank rows; `rows` as a list mixes filled and blank. `[["cap","cape"], [], []]` shows a worked first row, then write-in space, and `[["Shell", "", ""]]` gives a labeled row with blank cells students write in (say what goes in the blank, e.g. a ✓, yes/no or a word, in the instruction line above). |
| `number_line` | A drawn number line (`min`, `max`, `ticks`, optional `marks`). `ticks` omitted defaults to 10 evenly spaced segments; `ticks: 0` draws a bare line with only the `min`/`max` end labels and no tick marks, for students to partition themselves. |
| `source_card` | A primary or secondary source excerpt students read: title/author/date + the excerpt text. |
| `answer_box` | Writing space after a task. With no `height_pt` it sizes itself to the grade band (K-2 ~200pt, 3-5 ~150pt, 6-8 ~130pt, 9-12 ~115pt). K-5 boxes draw ruled handwriting lines except in math, which defaults to open space; `ruled: true` draws lines at any grade — the surface for answers of composed sentences — and `ruled: false` gives open space for drawing or model-sketching. A task answered in a `fill_table` or on a `number_line` already has its surface. |
| `group` | Keeps a task's prompt, stimulus, supports, and answer box together so a page break never separates them. |
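
The defaults in the table can be sketched as below, which may help on the canvas, where you apply
them yourself. All four helpers are hypothetical, not the renderer's code. They assume `grade` is an
integer with K as 0, the math subject is spelled `"math"`, `ticks` counts segments, and `duration`
is a number of minutes.

```python
def answer_box_defaults(block, grade, subject):
    """Hypothetical helper: (height_pt, ruled). Assumes K is grade 0."""
    if grade <= 2:
        band_height = 200
    elif grade <= 5:
        band_height = 150
    elif grade <= 8:
        band_height = 130
    else:
        band_height = 115
    # K-5 is ruled except in math; an explicit value always wins.
    ruled_by_default = grade <= 5 and subject != "math"
    return block.get("height_pt", band_height), block.get("ruled", ruled_by_default)


def fill_table_rows(block):
    """Hypothetical helper: expand rows so every row has one cell per header."""
    width = len(block["headers"])
    rows = block.get("rows", block.get("blank_rows", 0))
    if isinstance(rows, int):
        rows = [[] for _ in range(rows)]  # a count means all-blank rows
    return [row + [""] * (width - len(row)) for row in rows]


def interior_ticks(block):
    """Hypothetical helper: tick positions between min and max."""
    segments = block.get("ticks", 10)  # assumption: ticks counts segments
    low, high = block["min"], block["max"]
    # With ticks: 0 the range is empty, which leaves a bare line.
    return [low + (high - low) * i / segments for i in range(1, segments)]


def minutes_match(blocks, duration):
    """Hypothetical check: phase minutes add up to shared.duration."""
    return sum(b["minutes"] for b in blocks if b["type"] == "phase_header") == duration


# Invented sample blocks.
word_pairs = {"type": "fill_table", "headers": ["Short a", "Long a"],
              "rows": [["cap", "cape"], [], []]}
phases = [
    {"type": "phase_header", "name": "Launch", "minutes": 10},
    {"type": "phase_header", "name": "Explore", "minutes": 25},
    {"type": "phase_header", "name": "Close", "minutes": 10},
]
```

For example, a grade 4 math `answer_box` with no options comes out about 150pt tall and unruled.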

---

## Word path only — how the renderer reads the file

Read this part on the Word path (`rendering/docx.md`); otherwise skip it.

- A section's `heading` renders as a large title directly above its blocks; a block's `label`
  renders as a bold lead-in on the block itself. Section titles are heading blocks (`h2`/`h3`), not
  bold paragraphs.
- A `paragraph` or `labeled` block is at most 3 sentences. Longer → split it, bullet it, or table
  it.
- Parallel variants (per-group supports, per-phase differentiation, tiered look-fors) go in ONE
  `table` block — rows = phases or features, columns = variants, ≤ ~25 words per cell.
- A `callout` marks the few moments a teacher must not miss; a phase reads as plain script with at
  most one or two callouts. Teacher asides (watch-fors, confer prompts) are `labeled` or
  `instructions` blocks.
- The standard is quoted verbatim once: the target-standard callout, assembled from `shared`.
- Number pairs inside a sentence are plain text ("2 → 10, 5 → 25"); a table is always its own block.
- Print-safety: never markdown pipe tables (use `table`/`data_table`); for number lines use the
  `number_line` block, not a digit string. Anything the teacher displays lives in the lesson plan's
  Materials and phase script; a student page carries only what is printed on it.
- Never write layout code and never edit a generated document directly — every change goes into
  `lesson.json` and is re-rendered (instant). **Do not open, cat, head, or grep the renderer
  scripts** (everything in `scripts/`) — their behavior is fully specified by `rendering/docx.md`;
  reading script source tells you nothing these instructions don't already state.
- Styling: `theme` fields (`primary`, `title_size`, `body_size`) apply to every document. Word
  documents use minimal color so they print cleanly in black-and-white; do not set per-section or
  per-phase colors.
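
The countable rules above can be sketched as a rough pass over the JSON, with no renderer involved.
`word_path_problems` and the sample section are hypothetical. It assumes a sentence ends at `.`, `!`
or `?` followed by whitespace or the end of the text, and it looks at top-level blocks only.

```python
import re

# Assumption: crude sentence boundary; abbreviations such as "e.g." are overcounted.
SENTENCE_END = re.compile(r"[.!?](?:\s|$)")
# A whole line that starts and ends with a pipe looks like a markdown table row.
PIPE_ROW = re.compile(r"^\s*\|.*\|\s*$", re.MULTILINE)


def word_path_problems(section):
    """Hypothetical check for one section's top-level blocks."""
    problems = []
    if "color" in section:
        problems.append("per-section color")
    for block in section["blocks"]:
        if block["type"] in ("paragraph", "labeled"):
            if len(SENTENCE_END.findall(block["text"])) > 3:
                problems.append("more than 3 sentences")
            if PIPE_ROW.search(block["text"]):
                problems.append("markdown pipe table")
        elif block["type"] == "table":
            cells = (cell for row in block["rows"] for cell in row)
            if any(len(str(cell).split()) > 25 for cell in cells):
                problems.append("table cell over 25 words")
    return problems


# Invented section: a color override, a four-sentence paragraph and a pipe table.
draft = {
    "heading": "Explore",
    "color": "blue",
    "blocks": [
        {"type": "paragraph", "text": "Hand out tiles. Pair up. Build it. Compare."},
        {"type": "paragraph", "text": "| x | y |\n| 2 | 10 |"},
        {"type": "labeled", "label": "Watch for", "text": "Pairs like 2 → 10, 5 → 25."},
    ],
}
problems = word_path_problems(draft)
```

Treat a hit as a prompt to reread the block: the ~25-word limit is approximate, and judgment rules
such as which moments deserve a `callout` are not covered.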

### Supplementary artifacts in their best format (Word path; on the canvas they are more artboards)

The `lesson.json` pipeline is for the lesson's document set: pages a student or teacher reads or
writes on. An artifact whose value depends on its form (exact card dimensions for cutting,
poster-scale type) belongs outside it, as its own file in whatever format produces the best version
(e.g. a print-ready PDF). Use your judgment to pick the format, source any shared content from
`shared` so pages can't drift, and name the file in Materials like any other page.
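
A minimal sketch of such a file: cut-out word cards at exact dimensions, with the words read from
`shared`. SVG as the format, the key `word_cards`, the 60 × 40 mm card size, US Letter paper and
`card_sheet` are all assumptions for illustration.

```python
import json
from xml.sax.saxutils import escape

# Hypothetical key and invented words.
lesson = json.loads(
    '{"shared": {"word_cards": {"type": "list", "items": ["cap", "cape", "tap", "tape"]}}}'
)

# Assumed sizes in millimetres; the page is US Letter.
PAGE_W, PAGE_H = 215.9, 279.4
CARD_W, CARD_H, MARGIN, PER_ROW = 60, 40, 15, 3


def card_sheet(words):
    """Hypothetical helper: one SVG page, one outlined card per word."""
    # Matching the viewBox to the page size makes one user unit equal 1 mm.
    parts = [
        f'<svg xmlns="http://www.w3.org/2000/svg" width="{PAGE_W}mm" '
        f'height="{PAGE_H}mm" viewBox="0 0 {PAGE_W} {PAGE_H}">'
    ]
    for index, word in enumerate(words):
        row, col = divmod(index, PER_ROW)
        x, y = MARGIN + col * CARD_W, MARGIN + row * CARD_H
        parts.append(
            f'<rect x="{x}" y="{y}" width="{CARD_W}" height="{CARD_H}" '
            'fill="none" stroke="black" stroke-width="0.3"/>'
        )
        # Center the word in the card; escape() guards against &, < and >.
        parts.append(
            f'<text x="{x + CARD_W / 2}" y="{y + CARD_H / 2}" font-size="12" '
            f'text-anchor="middle" dominant-baseline="middle">{escape(word)}</text>'
        )
    parts.append("</svg>")
    return "\n".join(parts)


svg = card_sheet(lesson["shared"]["word_cards"]["items"])
```

At these sizes one page holds six rows of three cards, and the sketch does not paginate beyond that.
The dimensions hold only when the sheet is printed at 100% scale.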

---

Copyright 2026 Anthropic, PBC · Copyright 2026 Learning Commons · SPDX-License-Identifier: Apache-2.0
