# Math — lesson pedagogy

Loaded by `k12-lesson-plan-creation` when the subject is **math**.

## Clarify
Before asking anything, assess the following from all available conversation signals:

**1. State detection.** Scan the conversation for any state signal: the teacher names a state, uses state-specific codes (TEKS, SOL, OAS, CA-CCSS, etc.), or says "I teach in [state]." If you find one, store it as `state = [state name]`, pass it as the jurisdiction in the KG standard lookup, and update the default standards framework to match.

**2. Curriculum detection.** Determine whether the teacher is likely using the IM (Illustrative Mathematics) curriculum. Look for signals anywhere in the conversation, not just in the current prompt: an explicit name ("IM", "Illustrative Mathematics", "IM 360"), IM-specific terminology (MLRs, cool-down, "Stronger and Clearer Each Time", IM unit or lesson references), or context that makes IM use probable. If signals are present, treat the lesson as **IM-confirmed** and proceed. If they are absent, treat it as **not IM-confirmed**.

When key information is missing, ask in this priority order: (1) grade level if missing, (2) topic if missing, (3) curriculum if not inferable, (4) state if not inferable. Infer everything else. Apply these defaults silently: 45–60 min, universal access design, and CCSS (overridden by the state's framework when state detection finds one).
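
A minimal sketch of the detect-then-ask order, assuming the conversation is available as a list of strings. The function names, the partial code-to-state table, and the patterns are illustrative assumptions; keyword matching cannot capture "context that makes IM use probable", which still takes judgment.

```python
import re

# Assumption: partial lookup covering only the codes named in this section.
STATE_CODES = {"TEKS": "Texas", "SOL": "Virginia", "OAS": "Oklahoma", "CA-CCSS": "California"}
# Assumption: explicit IM names and terms only; contextual signals are not modeled.
IM_PATTERNS = [r"\bIM\b", r"Illustrative Mathematics", r"\bMLR",
               r"(?i)cool-down", r"(?i)stronger and clearer each time"]
ASK_PRIORITY = ["grade", "topic", "curriculum", "state"]


def detect_state(messages):
    """Return a state from a standards code or an 'I teach in ...' phrase, else None."""
    text = "\n".join(messages)
    for code, state in STATE_CODES.items():
        if re.search(rf"\b{re.escape(code)}\b", text):
            return state
    match = re.search(r"I teach in ([A-Z][a-z]+(?: [A-Z][a-z]+)?)", text)
    return match.group(1) if match else None


def is_im_confirmed(messages):
    """Search every message, not just the latest prompt."""
    text = "\n".join(messages)
    return any(re.search(pattern, text) for pattern in IM_PATTERNS)


def questions_to_ask(known):
    """List the still-unknown fields in priority order."""
    return [field for field in ASK_PRIORITY if not known.get(field)]


chat = ["We use IM 360 this year.", "Can you align this to TEKS?"]
known = {"state": detect_state(chat),
         "curriculum": "IM" if is_im_confirmed(chat) else None}
print(questions_to_ask(known))  # ['grade', 'topic']
```

Running detection first means the teacher is asked only for what the conversation has not already supplied.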

---

## Standards grounding

Follow **Step 2 — Ground in standards** in SKILL.md: if the Learning Commons Knowledge Graph
is connected, use the Mathematics section of `references/learning-commons-kg.md`; if not,
proceed from best knowledge and add the disclaimer footer.

## Build the lesson

**For all lessons:**
Include at least one visual scaffold (a `data_table`, `number_line`, or `fill_table`
organizer). Register it in `shared` and pull it into the lesson plan with the
teacher-facing rationale beside it. Whether it also appears on the student page depends on
what it is: a blank `fill_table` students complete or a `number_line` they mark belongs on
the worksheet; a worked reference table that shows the operation or answer structure is
teacher-only, because printing it gives away the thinking.
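
The placement rule can be sketched as a small decision function. The two boolean flags are hypothetical names used only for illustration; the block types and `student_materials` come from this file, and the `lesson_plan` page id comes from `references/lesson-json.md`.

```python
SCAFFOLD_TYPES = {"data_table", "number_line", "fill_table"}


def pages_for(scaffold):
    """Return the pages a visual scaffold should be pulled into."""
    if scaffold["type"] not in SCAFFOLD_TYPES:
        raise ValueError(f"not a visual scaffold: {scaffold['type']}")
    pages = ["lesson_plan"]  # every scaffold appears teacher-side
    # Hypothetical flags: students get it only if they use it and it reveals no answer structure.
    if scaffold["students_use_it"] and not scaffold["shows_answer_structure"]:
        pages.append("student_materials")
    return pages


blank = {"type": "fill_table", "students_use_it": True, "shows_answer_structure": False}
worked = {"type": "data_table", "students_use_it": False, "shows_answer_structure": True}
print(pages_for(blank))   # ['lesson_plan', 'student_materials']
print(pages_for(worked))  # ['lesson_plan']
```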

Keep the overall timing and the timing of each section realistic; do not overload the lesson.

### Curriculum branching — apply before drafting

**If IM-confirmed:**
Use **Launch → Explore → Discuss → Synthesize → Exit Ticket** exactly. Apply IM-specific features:
- Discourse: *Compare and Connect*, *Stronger and Clearer Each Time*, *Think-Pair-Share*
- MLRs: use KG recommendations; otherwise default to MLR 2 (Collect and Display) in Explore, MLR 7 (Compare and Connect) in Discuss, MLR 8 (Discussion Supports) where discussion needs support
- Name 2–3 SMPs verbatim in Section 1; keep tone teacher-friendly, not academic
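
A minimal sketch of the MLR fallback. The function name and its parameters are used only for illustration.

```python
DEFAULT_MLRS = {
    "Explore": ["MLR 2 (Collect and Display)"],
    "Discuss": ["MLR 7 (Compare and Connect)"],
}


def choose_mlrs(kg_recommendations=None, needs_support=()):
    """Prefer KG recommendations; otherwise use the defaults plus MLR 8 where needed."""
    if kg_recommendations:
        return kg_recommendations
    # Copy the lists so the shared defaults are never mutated.
    plan = {phase: list(routines) for phase, routines in DEFAULT_MLRS.items()}
    for phase in needs_support:
        plan.setdefault(phase, []).append("MLR 8 (Discussion Supports)")
    return plan


print(choose_mlrs(needs_support=["Discuss"])["Discuss"])
# ['MLR 7 (Compare and Connect)', 'MLR 8 (Discussion Supports)']
```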

**If not IM-confirmed:**
Use **Launch → Explore → Discuss → Synthesize → Exit Ticket** (problem-based). Do NOT use IM-specific terminology: no MLR names, no *Compare and Connect*, no *Stronger and Clearer Each Time*. Use Think-Pair-Share and Turn-and-Talk.
- **K–2**: CGI (Cognitively Guided Instruction)
  - Explore must include at least one start-unknown and one change-unknown problem
  - For add/subtract story-problem standards, the set spans all four situation types (add-to, take-from, put-together/take-apart, compare)
  - The exit ticket must target start-unknown or change-unknown
  - No strategy modeling before students attempt the problem
  - The visual model students use (tape diagram, number bond, drawing) appears in the materials themselves, on the worksheet or anchor chart, not as an offer
- **3–5**: Problem-based, gradual release; array/area models in Discuss
- **6–8**: Problem-based; ratio tables, double number lines, coordinate graphs
- **9–12**: Mathematical modeling; formalize notation in Synthesize, not Launch
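
The checkable parts of the non-IM K–2 rules might look like this. The `situation` and `unknown` tags and the function name are hypothetical.

```python
IM_ONLY_TERMS = ["MLR", "Collect and Display", "Compare and Connect",
                 "Discussion Supports", "Stronger and Clearer Each Time"]
SITUATIONS = {"add-to", "take-from", "put-together/take-apart", "compare"}
HARD_UNKNOWNS = {"start", "change"}


def k2_issues(explore, problem_set, exit_ticket, plan_text, story_standard=True):
    """Return rule violations for a non-IM K-2 draft; an empty list means none found."""
    issues = [f"IM-only term: {term}" for term in IM_ONLY_TERMS if term in plan_text]
    unknowns = {p["unknown"] for p in explore}  # hypothetical tag
    issues += [f"Explore lacks {u}-unknown" for u in sorted(HARD_UNKNOWNS - unknowns)]
    if story_standard:
        # The problem set must span all four types.
        covered = {p["situation"] for p in problem_set}
        issues += [f"missing situation: {s}" for s in sorted(SITUATIONS - covered)]
    if exit_ticket["unknown"] not in HARD_UNKNOWNS:
        issues.append("exit ticket must be start- or change-unknown")
    return issues


explore = [
    {"situation": "add-to", "unknown": "start"},                   # ? + 5 = 12
    {"situation": "take-from", "unknown": "change"},               # 12 - ? = 7
]
problem_set = [
    {"situation": "add-to", "unknown": "result"},                  # 6 + 3 = ?
    {"situation": "take-from", "unknown": "change"},               # 10 - ? = 4
    {"situation": "put-together/take-apart", "unknown": "total"},  # 7 + 5 = ?
    {"situation": "compare", "unknown": "difference"},             # 12 - 7 = ?
]
exit_ticket = {"situation": "take-from", "unknown": "start"}       # ? - 4 = 9
print(k2_issues(explore, problem_set, exit_ticket, "Use Turn-and-Talk."))  # []
```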

### Problem set — structural variety is required, not optional

Before writing the practice problems (`shared.p1`..`pN`), ENUMERATE the standard's
structural cases: the full span from the baseline case (the one every student must clear)
to the structurally hardest case (the one students most often get wrong). Hardest cases
include:
- start-unknown for K–2 story problems
- a product smaller than both factors for decimal multiplication
- the missing-leg case for the Pythagorean theorem
- a midpoint or just-below-boundary number for rounding
- a linear-but-not-proportional relationship for proportionality
- and so on for other standards

Then write the set so EVERY enumerated case is a numbered, required problem (or the exit
ticket), with its case named in that problem's `teacher` facet.
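
To make the span concrete, here is one possible baseline/hardest pair for each standard named. The numbers are illustrative choices, not prescribed items.

$$
\begin{array}{lll}
\textbf{Standard} & \textbf{Baseline} & \textbf{Hardest} \\
\text{Story problems} & 7 + 5 = \square & \square + 5 = 12 \\
\text{Decimal multiplication} & 3 \times 0.4 = 1.2 & 0.4 \times 0.3 = 0.12 < 0.3 < 0.4 \\
\text{Pythagorean theorem} & c = \sqrt{5^2 + 12^2} = 13 & b = \sqrt{13^2 - 5^2} = 12 \\
\text{Rounding (nearest 100)} & 420 \to 400 & 450 \to 500,\ 449 \to 400 \\
\text{Proportionality} & y = 2x & y = 2x + 3
\end{array}
$$

In the last row, $y = 2x + 3$ is linear but not proportional: $y/x$ is $5$ at $x = 1$ and $3.5$ at $x = 2$.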

Coverage rules:
- A structural case that appears only in prose — the SWBAT, an anticipated challenge, a
  teacher move, or the Discuss notes — does NOT count as covered. If the plan's prose names
  a case, a numbered problem must present it to students.
- Emphasizing the hardest case never licenses dropping the baseline case: a set of all-hard
  problems fails coverage exactly as a set of all-easy ones does.
- The standard's number domain is part of the variety: if the standard or SWBAT says
  rational numbers, at least one required problem uses fractions or decimals —
  whole-number-only sets do not cover it.
- Never relegate a required structural case to an optional extension or bonus — if it only
  appears as a challenge add-on, most students never meet it.
- State once which problem carries each case (exit ticket included) — a coverage gap
  should be visible at a glance, to you and to the teacher.
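
The coverage rules can be sketched as a map from each enumerated case to the required items that carry it. The `case`, `required`, and `operands` fields and both function names are hypothetical; only numbered problems and the exit ticket go into `items`, so prose mentions never count.

```python
from fractions import Fraction


def coverage(cases, items):
    """Map each case to the required items that carry it; bonus items are ignored."""
    carried = {case: [] for case in cases}
    for key, item in items.items():
        if item["required"] and item["case"] in carried:  # hypothetical fields
            carried[item["case"]].append(key)
    return carried


def uses_non_whole_numbers(items):
    """True if some required item has a fraction or decimal operand."""
    return any(Fraction(n).denominator != 1
               for item in items.values() if item["required"]
               for n in item["operands"])


cases = ["whole x decimal", "decimal x decimal", "product smaller than both factors"]
items = {
    "p1": {"case": cases[0], "required": True, "operands": ["3", "0.4"]},
    "p2": {"case": cases[1], "required": True, "operands": ["1.5", "2.4"]},
    "p3": {"case": cases[2], "required": False, "operands": ["0.4", "0.3"]},  # bonus only
}
gaps = [case for case, keys in coverage(cases, items).items() if not keys]
print(gaps)  # ['product smaller than both factors']
```

Here the hardest case is a gap because it appears only as a bonus; making `p3` required, or carrying the case in the exit ticket, closes it.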

### Section structure — both paths

1. **At a glance** — standard verbatim in a `special` callout (the ONE verbatim quote — everywhere else standards go by code + a short gist); a one-line lesson arc naming the phases with minutes ("Launch 8 → Explore 15 → Discuss 12 → Synthesize 5 → Exit 5") so the period's shape is visible before any detail; materials — name each item plainly (e.g. "Number cards 0-20"); SMPs named
2. **Learning goal** — Big Idea (enduring understanding, 1 sentence); SWBAT; Prerequisite (prior standard by code + one plain sentence on what students can already do and how today builds on it)
3. **Vocabulary & anticipated challenges** — 3–5 key terms with brief definitions; 2–3 misconceptions each as: *What students do* / *Why it happens* / *Teacher move*
4. **Lesson sequence**: phases per curriculum branch above
   - **Discuss gets at least 10 minutes** (in a short warm-up-style request, shrink the other phases, not Discuss)
   - In Explore: 3+ look-fors, each naming the student response, why it matters, and what to do with it; if the anchor task admits more than one correct response or equation, one look-for must say so explicitly so the teacher accepts all of them
   - In Discuss: at least one named student-to-student talk move (Think-Pair-Share, Turn-and-Talk, partner compare, agree/disagree) + specific discourse prompts (not generic)
5. **If you adapt this lesson** — last section, after the exit ticket: the 2–3 parts the lesson
   depends on, each named as the part itself (a noun phrase) with brief reasoning, including the
   lesson's central representation (the visual or model students work with) and its one-sentence
   why. Rationale lives here, after the teaching path — a teacher prepping reads the arc first, the
   reasoning second.
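
A minimal sketch that renders the one-line lesson arc and checks its timing. The function names are hypothetical; the 45–60 minute default and the 10-minute Discuss floor come from this file, and a shorter request would pass a different range.

```python
PHASES = ["Launch", "Explore", "Discuss", "Synthesize", "Exit"]


def arc_line(arc):
    """Render the arc shown in 'At a glance'."""
    return " → ".join(f"{phase} {arc[phase]}" for phase in PHASES)


def timing_issues(arc, low=45, high=60, min_discuss=10):
    """Flag a total outside [low, high] or a Discuss phase below its floor."""
    issues = []
    total = sum(arc[phase] for phase in PHASES)
    if not low <= total <= high:
        issues.append(f"total {total} min is outside {low}-{high}")
    if arc["Discuss"] < min_discuss:
        issues.append(f"Discuss needs at least {min_discuss} min")
    return issues


arc = {"Launch": 8, "Explore": 15, "Discuss": 12, "Synthesize": 5, "Exit": 5}
line = arc_line(arc)         # 'Launch 8 → Explore 15 → Discuss 12 → Synthesize 5 → Exit 5'
print(timing_issues(arc))    # [] (total is 45 minutes)
```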

## Exit ticket guidance

The exit ticket is the last phase in the Lesson sequence section (`from_shared:exit_ticket` under its phase header).

- It IS the **structurally hardest enumerated case** (from the problem-set enumeration above; K–2: start-unknown or change-unknown), never a mid-difficulty stand-in. Pick it with the **misconception test**: a student who holds the lesson's primary anticipated misconception must get the exit ticket WRONG. If that student would get it right, you picked an affirming instance — swap it for the discriminating one (a lesson distinguishing X from not-X exits on the not-X case; a lesson fixing a placement habit exits where that habit produces a wrong answer). Name the case in `shared.exit_ticket.teacher`.

- **Verify the exit ticket and every answer key by working the problem**: the stated answer is the one the problem actually produces, and the operation count matches the standard (a one-step-equation lesson exits on a one-step equation).

- 3 sort buckets — *Got it* / *Almost there* / *Needs re-teaching* — **each with explicit criteria** describing what a response in that bucket contains (e.g. "Got it: correct equation with the unknown where it lives in the story", not the bare label); all three criteria appear in the lesson plan, never truncated to labels.
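
The misconception test and the answer-key check can be sketched for a proportionality lesson, assuming the primary misconception is "any constant rate of change means proportional". The tables, the modeled misconception, and all function names are illustrative assumptions.

```python
from fractions import Fraction


def is_proportional(points):
    """Correct reasoning: y/x is the same for every point (x must be nonzero)."""
    return len({Fraction(y, x) for x, y in points}) == 1


def constant_rate_means_proportional(points):
    """Assumed misconception: checks only for a constant rate of change."""
    rates = {Fraction(y2 - y1, x2 - x1)
             for (x1, y1), (x2, y2) in zip(points, points[1:])}
    return len(rates) == 1


def discriminates(item, correct, misconception):
    """Misconception test: the student holding it must get the item wrong."""
    return correct(item) != misconception(item)


affirming = [(1, 2), (2, 4), (3, 6)]       # y = 2x
discriminating = [(1, 5), (2, 7), (3, 9)]  # y = 2x + 3
for item in (affirming, discriminating):
    print(discriminates(item, is_proportional, constant_rate_means_proportional))
# False
# True

# Verify the key by working the problem: the stated answer must match the computed one.
stated_key = False  # "not proportional"
assert is_proportional(discriminating) == stated_key
```

Both students answer "proportional" on the first table, so it cannot separate them; only the not-proportional table works as the exit ticket.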

---

## Writing lesson.json — math mapping

*Every path writes this mapping into `lesson.json` (5a). Beyond that, it decides the content and
which page carries it, never the layout.*

When you reach Step 5 (Output) in SKILL.md, register math content in `shared` and compose
`documents[]` like this:

- `shared.subject`: `"Mathematics"`; `shared.smps`: the 2–3 SMPs, named verbatim.
- `shared.standard_code` / `shared.standard_text`: the CCSS-M standard (or the detected state's
  standard), verbatim.
- `shared.anchor_task`: `{teacher: <launch script + facilitation note>, student: <the task as
  the student reads it, second person>}`.
- Each practice problem as its own key, `shared.p1`..`pN`: `{student: <prompt text>}`, plus
  `{teacher: <what to watch for on this item>}` (required to name the case when the problem
  carries a structural case, optional otherwise) and, optionally, `stimulus: [blocks]` (a
  `data_table` the problems share, a `number_line`, etc.). A data set used by several
  problems can be its own key (e.g. `shared.prices_table`), pulled once before the set.
- Register the visual scaffold as its own `shared` key (e.g. `shared.hundreds_chart`,
  `shared.prices_table`, `shared.tape_diagram`) — a `data_table`, `number_line`, or
  `fill_table` block — and pull it into the lesson plan next to the rationale. Pull it onto
  the student page only when it is something students work with (a blank organizer, a number
  line to mark, the data set the problems analyze); a worked reference table the teacher
  uses to structure the mini-lesson stays teacher-side.
- `shared.exit_ticket`: `{student: <prompt: a fresh item, never a duplicate of a practice
  problem>, teacher: <structural case + collection note>}`. The sort criteria are a `cards` block
  you place in the lesson plan after pulling the exit ticket (see `references/example_lesson.json`).
- `shared.vocabulary`, `shared.misconceptions`, `shared.look_fors`: register each as the
  block you want rendered (a `table` for misconceptions, a `list` for look-fors) — there is
  no special-case rendering by key name.
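
A partial sketch of `shared` for a grade 7 proportionality lesson, following the mapping above. The top-level keys come from this file; the fields inside blocks (`headers`, `rows`, and `items`) follow the schema in `references/lesson-json.md`, and the lesson text is sample content.

```python
import json

shared = {
    "subject": "Mathematics",
    "smps": ["Make sense of problems and persevere in solving them.",
             "Construct viable arguments and critique the reasoning of others."],
    "standard_code": "7.RP.A.2",
    "standard_text": "Recognize and represent proportional relationships between quantities.",
    "anchor_task": {
        "teacher": "Show the table without comment; give two minutes of quiet thinking.",
        "student": "Look at the prices. What do you notice about the cost per notebook?",
    },
    # Block fields: headers and rows.
    "prices_table": {"type": "data_table", "headers": ["Notebooks", "Cost ($)"],
                     "rows": [[1, 2], [2, 4], [3, 6]]},
    "p1": {
        "student": "Is cost proportional to the number of notebooks? Explain.",
        "teacher": "Case: baseline, proportional. Watch for unit-rate reasoning.",
    },
    "exit_ticket": {
        "student": "A bike rental costs $5 for 1 hour, $7 for 2 hours, and $9 for 3 hours. "
                   "Is cost proportional to time? Explain.",
        "teacher": "Case: linear but not proportional. Collect at the door.",
    },
    # Registered as the block to render; the key name gets no special handling.
    "look_fors": {"type": "list", "items": ["Divides cost by quantity for every row."]},
}

# The exit ticket must be a fresh item, not a copy of any practice prompt.
practice = [v["student"] for k, v in shared.items() if k[0] == "p" and k[1:].isdigit()]
assert shared["exit_ticket"]["student"] not in practice
fragment = json.dumps({"shared": shared}, indent=2)
```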

**Student page layout** (the `id: "student_materials"` document) — start from this skeleton
and adapt:

```
sections:
  "<warm-up heading, kid-facing>"  group[ from_shared:anchor_task, answer_box ]
  "<practice heading>"     optional callout(student-note) — a brief reminder, only when one helps
                           from_shared:<visual-scaffold key>   ← only when it is something
                             students work with (blank fill_table, number_line, the data
                             set the problems analyze) — a worked reference table is
                             teacher-only
                           for each problem k:
                             group[ {type: from_shared, key: pk, label: "k"},
                                    answer_box (bare -- it sizes to the grade band;
                                    ruled: true when the answer is composed sentences) ]
                           on the ONE problem whose hard part is the writing move, its
                             group also carries the sentence support -- plain text before
                             the answer_box (see Sentence supports in `references/output.md`)
                           page_break
  "<exit heading, kid-facing>"     group[ from_shared:exit_ticket, answer_box ]
```
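
One way the student-page skeleton could expand into data. The `from_shared` shape (`type`, `key`, `label`) and `ruled` come from the skeleton; the other fields and the `paragraph` type follow the schema in `references/lesson-json.md`; the helper names, headings, and text are sample content.

```python
def ref(key, label=None):
    """Build a from_shared reference, with an optional problem label."""
    block = {"type": "from_shared", "key": key}
    if label is not None:
        block["label"] = label
    return block


def group(*blocks):
    return {"type": "group", "blocks": list(blocks)}


def answer_box(ruled=False):
    """Bare by default; ruled only when the answer is composed sentences."""
    return {"type": "answer_box", "ruled": True} if ruled else {"type": "answer_box"}


def student_materials(n, scaffold=None, reminder=None, ruled=(), support=None):
    """support is (k, text): the ONE problem that carries a sentence support."""
    practice = []
    if reminder:
        practice.append({"type": "callout", "kind": "student-note",
                         "label": "Remember", "text": reminder})
    if scaffold:  # pass a key only for a scaffold students work with
        practice.append(ref(scaffold))
    for k in range(1, n + 1):
        blocks = [ref(f"p{k}", str(k))]
        if support and support[0] == k:
            blocks.append({"type": "paragraph", "text": support[1]})  # before the box
        blocks.append(answer_box(k in ruled))
        practice.append(group(*blocks))
    practice.append({"type": "page_break"})
    return {"id": "student_materials", "audience": "student",
            "eyebrow": "Mathematics", "title": "Student worksheet", "sections": [
        {"heading": "Warm up", "blocks": [group(ref("anchor_task"), answer_box())]},
        {"heading": "Practice", "blocks": practice},
        {"heading": "Show what you know", "blocks": [group(ref("exit_ticket"), answer_box())]},
    ]}


doc = student_materials(2, scaffold="prices_table", ruled={2},
                        support=(2, "I know this because ..."))
print([b["type"] for b in doc["sections"][1]["blocks"]])
# ['from_shared', 'group', 'group', 'page_break']
```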

**Observation template layout** (the `id: "observation_template"` document):

```
sections:
  "How to use this"        one-paragraph instructions
  "Look-fors"              from_shared:look_fors
                           fill_table headers=[Student, Strategy seen, Next step] blank_rows=8
  "Anticipated challenges" from_shared:misconceptions
  "Exit-ticket sort"       from_shared:exit_ticket
```
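
The observation template might be written out like this. The headings, shared keys, `headers`, and `blank_rows` come from the skeleton; the other fields and the `paragraph` type follow the schema in `references/lesson-json.md`; the eyebrow, title, and instruction text are sample content.

```python
def ref(key):
    """Build a from_shared reference to content registered once in shared."""
    return {"type": "from_shared", "key": key}


observation_template = {"id": "observation_template", "audience": "teacher",
                        "eyebrow": "Mathematics", "title": "Observation template", "sections": [
    {"heading": "How to use this",
     "blocks": [{"type": "paragraph",
                 "text": "Circulate during Explore and note one strategy per student."}]},
    {"heading": "Look-fors",
     "blocks": [ref("look_fors"),
                {"type": "fill_table",
                 "headers": ["Student", "Strategy seen", "Next step"],
                 "blank_rows": 8}]},
    {"heading": "Anticipated challenges", "blocks": [ref("misconceptions")]},
    {"heading": "Exit-ticket sort", "blocks": [ref("exit_ticket")]},
]}

# Collect the keys this document pulls; each must be registered in shared.
needed = [b["key"] for s in observation_template["sections"]
          for b in s["blocks"] if b["type"] == "from_shared"]
print(needed)  # ['look_fors', 'misconceptions', 'exit_ticket']
```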

Worked example: `references/example_lesson.json`.

---

Copyright 2026 Anthropic, PBC · Copyright 2026 Learning Commons · SPDX-License-Identifier: Apache-2.0
