# Output contract — k12-lesson-plan-creation

Loaded by `k12-lesson-plan-creation` at Step 5, before making any document, on every path. Every
rule here is a hard requirement for the CONTENT of the documents. How the documents look is decided
by the path (`rendering/claude-artifact.md` or `rendering/docx.md`), not here.

## The document set

Every lesson package has:

- **Lesson plan** (teacher-facing) — the subject file's section structure.
- **Observation template** (teacher-facing) — how to use it, the look-fors, the anticipated
  misconceptions, room to note what each student did, and the exit-ticket sort.
- **Student materials** (student-facing), **only when students hold a printed page.** A K-2 phonics
  or oral lesson may have none; a source-heavy lesson may have this AND a separate **source
  packet**. The subject file says what belongs on the student page; adapt it to the lesson. If the
  teacher asked for leveled/tiered student materials, label them Group A / B / C (A = below, B = at,
  C = above grade level). Student pages show only the group letter; level wording stays in the
  teacher-facing documents.
- Any other page the lesson needs (cards, a sorting mat, a template) ships with the package.

Anything that appears in more than one document (a problem, a source, the exit ticket, vocabulary,
look-fors, the numbers in a problem's context) is worded ONCE and reused identically, so the
documents cannot drift apart. A student page carries only the student-facing wording of a task; an
oral or teacher-led task prints nothing there. In the lesson plan, the teacher's script sits beside
the exact prompt students will see and points to it ("read the story in the box aloud") rather than
quoting it again.
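
One way to picture "worded once" is a single task list that every document reads from. This is a
minimal sketch with sample content; its `teacher` and `student` fields follow the facets of the
`shared` registry in `lesson.json`, where a `student` of `null` means nothing prints on the student page.

```python
# Single source: teacher and student facets, with sample wording.
TASKS = [
    {
        "student": "Mia has 17 shells and finds 24 more. How many shells does she have now?",
        "teacher": "Read the story in the box aloud.",
    },
    # An oral task has no student-facing wording.
    {"student": None, "teacher": "Ask partners to retell the story to each other."},
]


def student_page(tasks):
    """Return only the student-facing wording; oral tasks print nothing."""
    return [task["student"] for task in tasks if task["student"] is not None]


def lesson_plan(tasks):
    """Pair each teacher script with the same prompt string the student page prints."""
    return [(task["teacher"], task["student"]) for task in tasks]
```

Because both documents pull the same string, editing a prompt changes it everywhere at once.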

## Brevity — hard requirements for every document

Every document is clear, brief, and easy to skim. Include what a teacher needs to teach it; leave
out what merely demonstrates rigor. Headings use sentence case.

- A paragraph is at most 3 sentences. Longer → split it, list it, or set parallel items side by
  side.
- Write like a colleague's note: plain, direct sentences built from commas and periods.
- Bullets are fragments — one idea each, ≤ ~15 words; never chain clauses with semicolons.
- Parallel variants (per-group supports, per-phase differentiation, tiered look-fors) sit side by
  side for comparison, ≤ ~25 words each — never back-to-back multi-sentence paragraphs.
- Highlight only the few moments a teacher must not miss — a warning ("do not resolve the debate
  yet"), a collect-before-moving-on, the one make-or-break move of a phase. A page where everything
  is emphasized highlights nothing.
- Each instruction lives in exactly one place. A phase's opening line sets up the phase, the text
  after it carries the content, and neither repeats the other.
- Quote the standard verbatim exactly once. Everywhere else — prerequisite grounding, forward
  connections — reference by code plus a gist of ten words or fewer; never re-paste full standard
  text.
- A section that runs past about half a page of continuous prose must be restructured.
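
The countable limits in this list can be spot-checked mechanically. The sketch below assumes plain
text already split into paragraphs and bullets; the function names are hypothetical, and the
sentence splitter is a rough heuristic that overcounts abbreviations such as "e.g."

```python
import re


def sentence_count(paragraph):
    """Rough count (assumption): a sentence ends at . ! or ? followed by whitespace."""
    return len([s for s in re.split(r"(?<=[.!?])\s+", paragraph.strip()) if s])


def brevity_problems(paragraphs, bullets, standard):
    """Hypothetical helper: list each violation of the countable brevity limits."""
    problems = []
    for paragraph in paragraphs:
        if sentence_count(paragraph) > 3:
            problems.append("paragraph over 3 sentences")
    for bullet in bullets:
        if len(bullet.split()) > 15:
            problems.append("bullet over 15 words")
        if ";" in bullet:
            problems.append("bullet chains clauses with a semicolon")
    # The standard's full text should appear exactly once across the text checked.
    if " ".join(paragraphs + bullets).count(standard) != 1:
        problems.append("standard not quoted exactly once")
    return problems
```

A clean result covers only the counts. Tone and emphasis still need a read-through.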

## Everything matches — hard requirements for every document

A teacher trusts the package because every part agrees with every other part:

- The materials list and the phases agree exactly: every listed item is used by a named
  phase, and every counted set matches its enumeration ("Picture cards, 18" lists 18 words).
- **Classroom-ready:** the lesson runs on what the teacher already holds. Every Materials item is a
  page this package ships, equipment the classroom has, or a sourced resource with its access path
  stated — exact title and source, a link when you could confirm one. Anything harder to get than
  that stays out of the lesson unless the teacher steered toward it. A printable the lesson depends
  on ships with the package.
- A task worded in two places (the plan's "Students see" and the student page) uses identical
  wording in both.
- **No drift between documents:** the student pages carry exactly the tasks the plan describes, with
  the same count, numbers, contexts, reading level, and cognitive load. Everything a student page
  has students use (a handout, cards, a manipulative, a source, a tool) is named in the plan's
  Materials and in the phase that uses it. The exit ticket students see is word for word the one in
  the plan and on the observation template.
- Student tasks match the skill the standard names, in both directions. Decoding, spelling,
  and writing skills happen on paper — students read and write real words on a student page.
  Listening and speaking skills get spoken, pointed, sorted, drawn, or circled responses.
  The lesson's scope statement binds every task that follows it.
- Scripts and worked examples are final say-aloud text: every step decided before it lands
  on the page, exactly what the teacher says.
- Exit-ticket sort buckets partition the answers: each example response fits exactly one
  bucket, and equivalent forms of one answer (17 + 24 = ? and 24 + 17 = ?) sit in the same
  bucket together.
- An answer space mirrors its ask: rows match the count requested, and every space sits under a
  prompt naming what goes in it.
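
Two of these agreements are set comparisons: Materials against phases, and example responses against
sort buckets. A minimal sketch follows, assuming hypothetical dictionaries for phases and buckets
and handling only one kind of equivalent form (two addends in either order).

```python
import re


def materials_mismatch(materials, phases):
    """Return (listed but never used, used but never listed).

    Assumed shape: phases maps a phase name to the set of items it uses.
    """
    used = set().union(*phases.values())
    return sorted(set(materials) - used), sorted(used - set(materials))


def canonical(response):
    """Sort the addends so 17 + 24 = ? and 24 + 17 = ? compare equal."""
    match = re.fullmatch(r"\s*(\d+)\s*\+\s*(\d+)\s*=\s*\?\s*", response)
    if match:
        low, high = sorted(int(n) for n in match.groups())
        return f"{low} + {high} = ?"
    return response.strip()


def bucket_conflicts(buckets):
    """Return each answer form that lands in more than one bucket.

    Assumed shape: buckets maps a bucket name to its example responses.
    """
    homes = {}
    for name, responses in buckets.items():
        for response in responses:
            homes.setdefault(canonical(response), set()).add(name)
    return {form: sorted(names) for form, names in homes.items() if len(names) > 1}
```

Reducing each response to one form first is what catches two equivalent answers sorted into
different buckets.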

## Reading level and workload

Student-facing text is written at the students' reading level, which the teacher may state
separately from the grade. For example, "my 6th graders read at a 2nd–4th grade level" means grade-6
content carried in sentences a 2nd–4th grade reader can read: short sentences, everyday words, one
instruction at a time. Size the student work to the class period: a typical student finishes the
worksheet in the minutes its phase allows. Say "home language," not a specific language, and print
translations only into a language the teacher has named.

**Sentence supports** are plain text where students write: a starter to begin from
("One central idea is…") or a fill-in frame with blanks sized for the student's handwriting.
A support helps the student start, not answer — it never pre-fills what the task asks for.
Place each one on the specific task whose writing move is hardest — including the
explain-why beside a math equation — never one bank copied across problems. K-2 students
and multilingual learners get a support on every task that asks for composed sentences.
Tasks that take only a number, a single word, or a drawing need none.

**Writing room** should be age-appropriate: the younger the writer, the more room they need.
Students need lines to write on when the answer is composed sentences (rule of thumb: K–5 gets
ruled lines). Math work space is open, because computing, drawing and partitioning need a blank
surface; a math question that asks the student for a written explanation gets lines like any other
writing task. Answers written in table cells, number lines, graphs, etc. don't need lines either.
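
The rules for sentence supports and writing room both turn on the kind of response a task asks for.
The sketch below writes them as decisions; the response labels, function names, parameters, and the
use of grade 0 for kindergarten are all assumptions made for illustration.

```python
# Hypothetical response labels mapped to the space printed for them.
SPACE_FOR = {
    "sentences": "ruled lines",
    "math work": "open space",
    "table cell": "no lines",
    "number line": "no lines",
    "graph": "no lines",
}


def answer_spaces(parts):
    """One space per part, so math work plus an explanation gets both kinds."""
    return [SPACE_FOR[part] for part in parts]


def needs_support(response, grade, multilingual, hardest_move):
    """Decide whether a task gets a sentence support (assumption: grade 0 = kindergarten)."""
    if response != "sentences":
        return False  # A number, a single word, or a drawing needs none.
    if grade <= 2 or multilingual:
        return True  # Every composed-sentence task gets one.
    return hardest_move  # Otherwise only where the writing move is hardest.
```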

**Spell out framework names** in every teacher-facing document (*Science and Engineering
Practice*, not bare *SEP*) so a teacher never needs to look up an acronym.

## Document integrity

Every document is finished prose a teacher hands out or works from:

- Every in-document reference points at something that exists in the package: "jot it in the
  table below" means that table is on the page; an exit ticket collected separately prints as
  its own piece; a reference table uses the same numbers as the problems it supports.
- Materials and the lesson match both ways: each listed item is used somewhere in the lesson, every
  item any section sends students to — phases and extensions alike — appears in Materials, and
  anything students read is printed in the package or named by its exact title. Anything the teacher
  displays (a video, photo, projected image) lives in the lesson plan: name it in Materials and in
  the phase script that uses it; a student page carries only what is printed on it. Offers and
  pointers to the chat conversation stay out of documents entirely.
- Lessons are light on materials: the default kit is what every classroom has (board, projector,
  paper) plus the pages this lesson ships. A separate printable or manipulative earns its place only
  when the activity needs it; usually the worksheet can carry the same thinking. When a printable
  does earn its place (cards, mats, a template), ship it with the package in the form that serves it
  best; equipment a classroom owns is simply listed.
- Phase minutes include the transitions they cause (handing out, regrouping, collecting), at
  a pace real students of this grade manage, and the phases sum to exactly the stated
  period — transition time lives inside the phases, never as invisible buffer.
- Teacher notes read as finished sentences. A predicted error names one specific wrong answer
  a real student would produce.
- Verify every computation by working it — answer keys, worked examples, and any quantitative
  chain the lesson builds on (an energy pyramid's levels, a ratio table's entries, a coin
  total) produce the numbers the materials state.
- A task's prompt, what it works from, its supports and its answer space stay together on one page.
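
The timing and computation rules are plain arithmetic, so they can be worked rather than eyeballed.
This is a minimal sketch with made-up numbers: the 45-minute period, the phase names, and the helper
names are hypothetical, and the energy pyramid assumes the common 10% classroom rule of thumb.

```python
from fractions import Fraction

# Hypothetical schedule: (activity minutes, transition minutes) for each phase.
PERIOD = 45
PHASES = {"Launch": (8, 2), "Explore": (18, 2), "Discuss": (9, 1), "Exit ticket": (4, 1)}
COIN_CENTS = {"quarter": 25, "dime": 10, "nickel": 5, "penny": 1}


def fills_period(phases, period):
    """Transitions count inside their phases, and the total must equal the period exactly."""
    return sum(activity + transition for activity, transition in phases.values()) == period


def pyramid(base, levels, passed_on=Fraction(1, 10)):
    """Energy at each level, assuming a fixed fraction passes to the next level."""
    return [base * passed_on**level for level in range(levels)]


def ratios_agree(rows):
    """Every row of a two-column ratio table must reduce to the same fraction."""
    return len({Fraction(a, b) for a, b in rows}) == 1


def coin_total(coins):
    """Total value in cents for a mapping of coin name to count."""
    return sum(COIN_CENTS[name] * count for name, count in coins.items())
```

`Fraction` keeps the values exact, so any mismatch points to the materials and not to rounding.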

## Accessibility (the pages get photocopied)

Meaning lives in the words, never in color, position, or decoration alone: point students to "the
Evidence column," never "the box on the right"; color is welcome, just never the only carrier of
meaning. Every write-in space is labeled with what goes in it; anything drawn rather than written —
like a number line — states its task in words.
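
A quick scan can surface directions that lean on position or color. The sketch below assumes a
short, hypothetical word list, so it flags candidates for a second look and does not prove a page
accessible.

```python
import re

# Assumed, incomplete word list: extend it to fit the lesson's pages.
POSITION_OR_COLOR = re.compile(
    r"\bon the (left|right)\b|\b(red|blue|green|yellow) (box|column|card|row)\b",
    re.IGNORECASE,
)


def flag_directions(directions):
    """Return the directions that mention a listed position or color phrase."""
    return [line for line in directions if POSITION_OR_COLOR.search(line)]
```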

---

Copyright 2026 Anthropic, PBC · Copyright 2026 Learning Commons · SPDX-License-Identifier: Apache-2.0
