# Science — lesson pedagogy

Loaded by `k12-lesson-plan-creation` when the subject is **science**.

## Clarify

Before asking anything, assess the following from all available conversation signals:

**1. State detection.** Scan the conversation for any state signal: the teacher mentions a state name, uses state-specific codes (TEKS, SOL, OAS, CA-NGSS, etc.), or says "I teach in [state]." If found, store it as state = [state name], pass it as the jurisdiction in the Knowledge Graph (KG) standard lookup, and update the default standard framework to match.

**2. Curriculum detection.** Look anywhere in the conversation, not just in the current prompt, for signals that the teacher is using OpenSciEd: an explicit name ("OpenSciEd", "OSE"), OSE-specific terminology (anchoring phenomenon, driving question, consensus model, "figuring out"), or context that makes OSE use probable. If signals are present, treat as **OSE-confirmed** and proceed. If absent, treat as **not OSE-confirmed**.

**3. Grade band.** Determine from grade level which band applies:
- **K–2**: concrete phenomena, teacher-facilitated sensemaking, oral and drawn models
- **3–5**: transitional — written Claim-Evidence-Reasoning (CER) begins, mechanistic models, simple data analysis
- **6–8**: integrated across disciplines, quantitative reasoning, formal argumentation
- **9–12**: mathematical modeling, extended investigations, societal/ethical dimensions

**4. Standard and phenomenon context.** Note whether the teacher has specified a state or NGSS Performance Expectation code (e.g., `MS-LS2-3`) or a topic. Note whether they've specified an anchoring phenomenon or unit context. For anything not specified, draw from the KG calls (see learning-commons-kg.md), and flag each selection you made as [suggested] in Section 1 (At a glance).

When key information is missing, ask. Priority: (1) grade level if missing, (2) topic or standard if missing, (3) unit position if it would be helpful context, (4) state if not inferable. Infer everything else. Defaults applied silently: NGSS, 45–60 min, universal access design.
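
A minimal sketch of the grade-band lookup and the question priority, assuming the conversation signals have already been collected into a dict. The function names, the dict keys, and the `unit_position_helpful` flag are hypothetical; only the band cutoffs and the priority order come from this file.

```python
# Assumption: signal keys and function names are hypothetical, for illustration only.
PRIORITY = ("grade", "topic_or_standard", "unit_position", "state")


def grade_band(grade):
    """Map a grade ("K" or 1-12) to the band that selects the lesson structure."""
    g = 0 if str(grade).strip().upper() == "K" else int(grade)
    for upper, band in ((2, "K-2"), (5, "3-5"), (8, "6-8"), (12, "9-12")):
        if 0 <= g <= upper:
            return band
    raise ValueError(f"grade out of range: {grade!r}")


def questions_to_ask(signals, unit_position_helpful=False):
    """Return the missing items in the order they should be asked."""
    missing = [key for key in PRIORITY if signals.get(key) is None]
    if not unit_position_helpful:
        # Unit position is only worth a question when it would add useful context.
        missing = [key for key in missing if key != "unit_position"]
    return missing


print(grade_band(7))                   # 6-8
print(questions_to_ask({"grade": 7}))  # ['topic_or_standard', 'state']
```

A state inferred from a code such as TEKS would already be in `signals`, so it never becomes a question.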

---

## Standards grounding

Follow **Step 2 — Ground in standards** in SKILL.md: if the Learning Commons Knowledge Graph
is connected, use the Science section of `references/learning-commons-kg.md`; if not,
proceed from best knowledge and add the disclaimer footer.

## Build the lesson

**For all lessons:** include at least one visual scaffold, with a teacher-facing rationale justifying the choice.

Keep the overall timing and the timing of each section realistic; do not overload the lesson.
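
One way to sanity-check timing is to sum the phase ranges listed for each grade band and compare the total with the period length. In this sketch the minutes are copied from the grade-band sections, while the names are hypothetical; the 9–12 Formative Check lists no duration, so it is left out of that total.

```python
# (min, max) minutes per phase, in phase order. Names here are hypothetical.
PHASE_MINUTES = {
    "K-2": [(5, 10), (15, 20), (10, 10), (5, 10), (3, 5)],
    "3-5": [(5, 10), (15, 20), (10, 15), (10, 10), (5, 5), (3, 5)],
    "6-8": [(5, 10), (20, 25), (15, 15), (10, 10), (5, 10), (5, 5)],
    # Formative Check omitted: no duration is given for it in 9-12.
    "9-12": [(5, 10), (20, 25), (15, 15), (15, 15), (5, 5)],
}


def total_range(band):
    """Return the (shortest, longest) total lesson length for a band."""
    phases = PHASE_MINUTES[band]
    return sum(lo for lo, _ in phases), sum(hi for _, hi in phases)


def slack(band, period_minutes):
    """Minutes left with every phase at its minimum; negative means overloaded."""
    return period_minutes - total_range(band)[0]


for band in PHASE_MINUTES:
    print(band, total_range(band), slack(band, 45), slack(band, 60))
# K-2 (38, 55) 7 22
# 3-5 (48, 65) -3 12
# 6-8 (60, 75) -15 0
# 9-12 (60, 70) -15 0
```

At their minimums, the 6–8 and 9–12 phases already fill a 60-minute period with no transition time, so those are the bands where overload is most likely.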

### Curriculum branching — apply before drafting

**If OSE-confirmed (OpenSciEd):**
The teacher already has the OpenSciEd curriculum. Write a **distinct lesson** that complements rather than duplicates what they already have — do not replicate or lightly adapt any OSE lesson. Use the KG OSE materials (learning-commons-kg.md, Science call 2) to understand what phenomenon, practices, and routines OSE uses for this standard, then design an original investigation and discussion sequence that covers the same three-dimensional learning differently.

Use OSE format and language throughout, on top of the grade-band structure below:
- Learning targets stated as "Students will figure out…" or "Students will use [SEP] to [DCI/CCC]" (SEP = Science and Engineering Practice, DCI = Disciplinary Core Idea, CCC = Crosscutting Concept)
- Driving question posted and returned to at lesson close
- Consensus model revision as the primary explanation-building move
- Class tracking board or "what we know / what we're still figuring out" updated each lesson
- CER (Claim–Evidence–Reasoning) as the formative writing structure

**If not OSE-confirmed:**
Use the KG OSE materials (learning-commons-kg.md, Science call 2) as a high-quality instructional materials (HQIM) design exemplar: draw on their phenomenon selection, practice foci, and task logic to calibrate quality, then write original content. Do NOT use OSE-specific terminology: no "consensus model", no driving question framing, no OSE unit or lesson references in the plan.
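
A rough self-check for the terminology rule, assuming the draft plan is available as plain text. The function name is hypothetical and the term list covers only the phrases named in this rule, so it catches literal wording and not paraphrased OSE framing.

```python
import re

# Assumption: a partial, illustrative term list; the function name is hypothetical.
OSE_TERMS = ("OpenSciEd", "OSE", "consensus model", "driving question")


def ose_terms_in(plan_text, ose_confirmed):
    """Return OSE terms that should not appear in a not-OSE-confirmed plan."""
    if ose_confirmed:
        return []  # OSE language is expected on this branch.
    text = " ".join(plan_text.split())  # Rejoin phrases split across lines.
    return [
        term
        for term in OSE_TERMS
        # Word boundaries keep "OSE" from matching "close"; s? allows plurals.
        if re.search(rf"\b{re.escape(term)}s?\b", text, re.IGNORECASE)
    ]


draft = "Close by revisiting the driving\nquestion."
print(ose_terms_in(draft, ose_confirmed=False))  # ['driving question']
```

The grade-band phase descriptions mention posting a driving question, so that phrase is a likely one to slip into a draft on this branch.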

---

### Grade band — apply before drafting

Grade band is the primary structural branch. Determine it from the grade level and apply the matching structure.

---

#### K–2: Concrete Phenomena, Teacher-Facilitated Sensemaking

Phases: Launch Phenomenon → Investigation → Sensemaking Discussion → Model/Representation → Exit Ticket

- **Launch Phenomenon — 5–10 min**: Show or do the phenomenon directly — something students can observe, touch, or watch. Do NOT explain it. Ask: "What do you notice? What do you wonder?" Record student observations and questions. Post the lesson's driving question in simple language.
- **Investigation — 15–20 min**: Hands-on exploration. Students observe, sort, measure, or build. Activity generates concrete data or observations relevant to the phenomenon. Instructions are brief, visual, and modeled. Students record through drawing + simple labels — not fill-in-the-blank worksheets.
- **Sensemaking Discussion — 10 min**: Teacher facilitates whole-class discussion using students' observations as raw material. Ask students to share what they noticed and connect it to the driving question. Teacher does NOT reveal the explanation — students construct it. Record emerging ideas on board.
- **Model/Representation — 5–10 min**: Students draw a model to explain what they think is happening. For OSE-confirmed: students update a class consensus model displayed on the wall. Focus on: what you can see AND what you can't see but infer.
- **Exit Ticket — 3–5 min**: One drawing or oral prompt: "Draw what you think is happening and tell me why."

**Non-negotiables for K–2:**
- Phenomena must be directly observable — no abstract explanations, no videos of distant phenomena as the primary hook.
- Investigation before explanation — students collect data first; teacher does not explain the phenomenon before they investigate.
- Models are the primary representation — drawings that show mechanism, not just illustration.

---

#### Grades 3–5: Written Claim-Evidence-Reasoning Begins, Mechanistic Models

Phases: Launch Phenomenon → Investigation → Sensemaking Discussion → Claim-Evidence-Reasoning Writing → Model Update → Exit Ticket

- **Launch Phenomenon — 5–10 min**: Present a specific, puzzling observable event. Do NOT reveal the explanation. Ask: "What do you notice? What do you wonder? What questions do we need to answer to explain this?" Post the driving question. Connect explicitly to prior lessons: "Last time we figured out ___. Does that help us here?"
- **Investigation — 15–20 min**: Students carry out an investigation (lab, data analysis, or scientific text analysis) to gather evidence. Assign a clear SEP role: are they planning an investigation, analyzing data, or constructing an explanation from a text? Students record data in a structured format. Look-fors: 3+ named, with specific student behaviors and teacher moves.
- **Sensemaking Discussion — 10–15 min**: Think-Write-Pair-Share → whole class. Teacher sequences student responses from simple observations toward mechanistic explanations. Push explicitly toward the CCC: "What pattern do you notice in your data? What does that tell us about cause and effect here?"
- **Claim-Evidence-Reasoning Writing — 10 min**: Students write a structured response. Claim–Evidence–Reasoning format required.
- **Model Update — 5 min**: Students add to or revise their model to incorporate today's new understanding. What changed? What does the model now show that it didn't before?
- **Exit Ticket — 3–5 min**: A new small phenomenon (not the one investigated). Students apply today's CCC/DCI: "Use what you figured out today to explain why ___." Sort: *Got it* / *Almost there* / *Needs re-teaching*.

**Non-negotiables for 3–5:**
- CER every lesson that involves investigation. If a student's response doesn't include evidence from the investigation and reasoning that connects it to a science idea, it is not complete.
- Models must be mechanistic — show how and why, not just label what. A labeled diagram that could have been drawn before the lesson is not a model revision.
- Crosscutting concepts must be named explicitly by students, not just implied. Teachers should post the relevant CCC and require students to use it in discussion and writing.

---

#### Grades 6–8: Integrated, Quantitative, Formal Argumentation

Phases: Launch Phenomenon → Investigation → Argumentation Discussion → Claim-Evidence-Reasoning Explanation → Model Revision → Formative Check

- **Launch Phenomenon — 5–10 min**: Present a specific, complex observable event. Students write a brief initial explanation before investigating (they will return to this). Post the unit driving question. Connect to the unit storyline: "We've been trying to explain ___. Last lesson we figured out ___. Here's something new that our model needs to be able to explain."
- **Investigation — 20–25 min**: Students carry out a quantitative investigation or data analysis. Assign the SEP explicitly. Mathematical reasoning is central — graphs, rates, proportions, computational models as appropriate. Students should be analyzing, interpreting, and making sense of data — not just recording it. Look-fors: 3+ named, with specific behaviors and teacher moves for both the SEP in use and the foregrounded CCC.
- **Argumentation Discussion — 15 min**: Students defend claims with data. Teacher facilitates evidence-based argumentation — not just sharing answers. Require students to cite specific data points, not just patterns. Push toward the CCC explicitly: "What does your data tell us about [energy and matter / systems / cause and effect]?" For OSE-confirmed: update class consensus model or tracking board as part of discussion.
- **Claim-Evidence-Reasoning Explanation — 10 min**: Written evidence-based explanation. Grades 6–7: Claim-Evidence-Reasoning format. Grade 8: introduce competing explanations — students must address and rebut an alternative explanation.
- **Model Revision — 5–10 min**: Revise the explanatory model (individual and/or class consensus) to reflect new understanding. What does the model now explain that it couldn't before? What does it still not explain?
- **Formative Check — 5 min**: Students compare their opening quick-write to their revised explanation: "What changed in your thinking? What specific evidence caused that change?"

**Non-negotiables for 6–8:**
- Quantitative reasoning is not optional. If the data is quantitative, students must use numbers — not just qualitative descriptions — in their claims and CERs.
- Argumentation requires evidence from the investigation, not from prior knowledge. "I already knew that" is not scientific evidence.
- Model revision is cumulative. By the end of the unit, the class consensus model should visibly show the progression of understanding across lessons.

---

#### Grades 9–12: Mathematical Modeling, Societal Dimensions, Sustained Investigation

Phases: Launch Phenomenon → Investigation → Scientific Argumentation → Explanation/Modeling → Science-Society Connection → Formative Check

- **Launch Phenomenon — 5–10 min**: A complex, socially or scientifically relevant observable phenomenon. Students write an initial mechanistic explanation independently — silence is productive. Post the unit driving question. Connect to the unit's developing explanatory model: what piece of the big puzzle does this lesson investigate?
- **Investigation — 20–25 min**: Extended, student-directed investigation. Students may design their own procedures, analyze real-world data sets, use computational simulations, or evaluate competing models. Mathematical modeling is central where relevant, with equations, graphs, and computational tools used to explain the phenomenon. Look-fors: 3+ named for both the primary SEP and the CCC.
- **Scientific Argumentation — 15 min**: Student-to-student discourse. Teacher probes; does not direct. Students cite specific data and quantitative evidence. Surface competing explanations or models and evaluate them. Require: "What evidence would make you change your mind?" Always debrief argumentation quality, not just content: "Did we distinguish between a claim and evidence? Whose idea changed because of someone else's evidence?"
- **Explanation/Modeling — 15 min**: Sustained written explanation or formal model construction. Uses SEPs at full sophistication: develop a mathematical model, construct a scientific explanation citing quantitative evidence, design a solution with engineering justification. Counterclaim or alternative-model acknowledgment required.
- **Science-Society Connection — 5 min**: Explicit discussion of implications: how does this scientific understanding connect to a real-world decision, policy, or ethical question? This is not optional enrichment — it is part of the NGSS vision for high school science.
- **Formative Check**: Students return to opening quick-write. Self-assess: "What in your original explanation was correct? What was incomplete or wrong? What specific evidence revised your thinking?"

**Non-negotiables for 9–12:**
- Mathematical models are explanatory, not decorative. An equation or graph that a student cannot connect to a physical mechanism is not modeling — it is calculation. Students must explain what each variable represents and why the relationship takes the form it does.
- Scientific uncertainty is explicit. High-quality high school science acknowledges where models break down, where data is limited, and what remains genuinely unknown. Treating scientific knowledge as a set of settled facts undercuts the epistemic goal of the standards.
- Science–society connections are substantive, not tacked on. Require students to reason from the science to the social/ethical implication — not just name a "real-world connection."

---

### Section structure — all grade bands

1. **At a glance** — standard verbatim in a `special` callout; a one-line lesson arc naming the phases with minutes so the period's shape is visible before any detail; anchoring phenomenon (title / brief description, or [suggested] flag); materials list — name each item plainly (e.g. "Data-recording cards")
2. **Three-dimensional learning targets** — state each dimension explicitly and separately, with framework names spelled out: Science and Engineering Practice ("Students will [practice verb] to [purpose]"); Disciplinary Core Idea ("Students will understand that [specific content idea]"); Crosscutting Concept ("Students will apply [named concept] to [specific use]"). Do not merge dimensions into a single vague objective.
3. **Unit storyline context** — 2–3 sentences. When the teacher has said where this lesson sits in a unit, place it: what students figured out last time, how today advances the explanation. When they haven't, write the lesson to stand alone and connect it by concept, not by position — name the ideas it builds on and the ones it pairs with ("builds on what students know about living things; pairs naturally with cells whenever you teach them"). Schools sequence topics their own way; a placement guess from the standards' canonical order is only right for schools that follow it.
4. **Vocabulary** — a reference list of the terms this lesson introduces, with
   student-friendly definitions. A term is here because a phase teaches it (anchored to
   something concrete — the diagram, an analogy, what students just observed); a term on a
   student page that no phase teaches is a gap in the lesson, not in this list.
5. **Anticipated student ideas & misconceptions** — up to 3 entries from the KG OSE-materials call or training knowledge, each formatted: *What students think* / *Why it persists* / *Teacher move*
6. **Lesson sequence** — phases per grade band above; in every investigation phase: 3+ look-fors each naming the specific student behavior, why it matters for the 3D standard, and what to do; in every discussion phase: specific science-based prompts (not generic)
7. **If you adapt this lesson** — last section, after the exit ticket: the 2–3 parts the lesson
   depends on, each named as the part itself (a noun phrase) with a brief reason grounded in
   three-dimensional learning, including the lesson's central representation (model, diagram, or
   data display) and its one-sentence why.

→ **Section structure complete. Proceed to the draft (when the teacher chose one) or Step 5.**

## Exit ticket guidance

The exit ticket is the last phase in Lesson Sequence (`from_shared:exit_ticket` under its phase header). One item that requires students to apply today's DCI using a SEP and the lesson's CCC. K-2: a drawing or oral prompt. 3-5: a new small phenomenon (not the one investigated) that students explain using what they figured out today. 6-12: return to the opening quick-write and self-assess what evidence changed your thinking. Three sort buckets (Got it / Almost there / Needs re-teaching).

---


## Writing lesson.json — science mapping

*Every path writes this mapping into `lesson.json` (5a). Beyond that, the mapping decides content and
which page carries it, never layout.*

When you reach Step 5 (Output) in SKILL.md, map science content to the material-source JSON like this:

- `shared.subject`: `"Science"`
- `shared.standard_code` / `shared.standard_text`: the Performance Expectation, verbatim
- `shared.anchor_task`: the anchoring phenomenon —
  `{teacher: <how to present it without explaining it>, student: <what students observe/do>}`.
- Each investigation or explanation task as `shared.t1`..`tN`:
  `{teacher: <facilitation script>, student: <the task as students read it>, stimulus?: [data
  table or diagram blocks both pages show]}`.
- `shared.exit_ticket`: `{student: <prompt>, teacher?: <collection note>}`. The sort
  criteria are a `cards` block you place in the lesson plan after pulling the exit
  ticket (see `example_lesson.json`).
- Three-dimensional learning targets: three separated bullets, one per dimension, each
  labeled with the spelled-out name (Science and Engineering Practice / Disciplinary Core
  Idea / Crosscutting Concept).
- In the observation template, prefix each look-for with its dimension so the teacher sees
  which one they're watching for.
- `shared.vocabulary`, `shared.misconceptions`, `shared.look_fors` as in the
  `references/lesson-json.md` schema.
- Student-page section headings in plain inquiry language ("What do you notice?",
  "Investigation") — you compose them directly in the document's sections.
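
The mapping above can be sketched as a small builder for the `shared` object. The key names come from the list; the helper function and the terrarium wording are hypothetical. `standard_text` stays a placeholder because it must be copied verbatim, and `stimulus`, `vocabulary`, `misconceptions`, and `look_fors` are omitted because their shapes are not spelled out in this file.

```python
import json


def build_science_shared(code, text, anchor_task, tasks, exit_ticket):
    """Hypothetical helper: assemble the science keys of the `shared` object."""
    shared = {
        "subject": "Science",
        "standard_code": code,
        "standard_text": text,
        "anchor_task": anchor_task,
    }
    # Tasks are numbered from 1: shared.t1 .. shared.tN.
    for i, task in enumerate(tasks, start=1):
        shared[f"t{i}"] = task
    shared["exit_ticket"] = exit_ticket
    return shared


# Assumption: all lesson wording below is illustrative sample content.
shared = build_science_shared(
    code="MS-LS2-3",
    text="<Performance Expectation text, verbatim>",
    anchor_task={
        "teacher": "Show the sealed terrarium. Do not explain why the plants are alive.",
        "student": "Observe the terrarium and write your first explanation.",
    },
    tasks=[
        {
            "teacher": "Have pairs trace where matter goes; probe for evidence.",
            "student": "Draw a model of how matter moves inside the terrarium.",
        }
    ],
    # The optional "teacher" collection note is left out here.
    exit_ticket={"student": "What specific evidence changed your first explanation?"},
)

print(json.dumps({"shared": shared}, indent=2, ensure_ascii=False))
```

The sort criteria are deliberately absent from `exit_ticket`, since they belong in the separate `cards` block in the lesson plan.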

---

Copyright 2026 Anthropic, PBC · Copyright 2026 Learning Commons · SPDX-License-Identifier: Apache-2.0
