# Social Studies — lesson pedagogy

Loaded by `k12-lesson-plan-creation` when the subject is **social studies / history**. This subject
follows the C3 inquiry arc, generates a **single lesson** positioned within a unit arc, and
**points to** primary sources rather than reproducing them.

Lessons follow the C3 Framework inquiry arc:
- Developing compelling and supporting questions — sparks curiosity and drives a unit
- Applying disciplinary concepts and tools — from civics, economics, geography, and history
- Evaluating sources and using evidence — disciplinary literacy and critical thinking
- Communicating conclusions and taking informed action — civic application

**C3 Framework note.** The C3 Framework is an *inquiry design* framework, not a standards document. Use C3 for instructional design (the inquiry arc, sourcing, argumentation, civic action), but the lesson's content scope and the verbatim standard must come from the **state** standard — never substitute a C3 dimension or indicator for the standard, and never fall back to C3 when a state standard is unavailable.

## Gather inputs

Before generating, ask for any of the following that the user has not already provided (items marked optional do not block generation):

- **Grade band**: K–2, 3–5, 6–8, or 9–12
- **Topic or era**: e.g., "Reconstruction," "the civil rights movement," "ancient Rome," "World War I"
- **Compelling question** (optional — you will draft one if not provided): a contestable, civically resonant question that could anchor a multi-day unit
- **Specific standard or focus skill** (optional): e.g., "causation," "sourcing," "continuity and change over time"
- **State** (required): Social studies standards are state-specific. If the teacher does not name a state and it is not inferrable, ask.

Do not ask about Taking Informed Action, multi-discipline integration, or curriculum context — those are out of scope for this skill.


## Standards grounding

Follow **Step 2 — Ground in standards** in SKILL.md: if the Learning Commons Knowledge Graph
is connected, use the Social Studies section of `references/learning-commons-kg.md`; if not,
proceed from best knowledge and add the disclaimer footer.

## Draft a compelling question (if not provided)

The compelling question must be:
- Genuinely contestable (not settled by a bare yes/no or a factual lookup)
- Civically or humanly resonant — students should feel it matters
- Answerable through historical evidence
- Appropriate in complexity for the grade band

Examples by grade band:
- K–2: "Why do people move to new places?" / "How do communities change over time?"
- 3–5: "Was Westward Expansion good for America?" / "What made the American Revolution possible?"
- 6–8: "Was World War I inevitable?" / "How did ordinary people shape the civil rights movement?"
- 9–12: "When is civil disobedience justified?" / "Did Reconstruction succeed or fail — and for whom?"


## Build the lesson plan

Build the lesson plan with the following sections — these become the `sections` array of the
`lesson.json` (the material source) in Step 5 — Output (one JSON section per `##` heading below; the template's
formatting hints map to renderer block types: blockquotes → `callout` blocks, bold labels →
`labeled` blocks, lists → `bullets`). Adjust vocabulary, task complexity, and source type by
grade band (see guidance below).
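
A minimal sketch of that hint-to-block mapping for one section. The block type names come from
this file; the `heading`, `blocks`, `kind`, `label`, `text`, and `items` keys come from the schema in
`references/lesson-json.md`.

```python
import json

# Formatting hint -> renderer block type, as described above.
BLOCK_FOR_HINT = {"blockquote": "callout", "bold_label": "labeled", "list": "bullets"}

# Example section with a heading and its blocks.
section = {
    "heading": "Compelling & supporting questions",
    "blocks": [
        {
            "type": BLOCK_FOR_HINT["blockquote"],
            "kind": "student-task",
            "label": "Compelling question",
            "text": "Was World War I inevitable?",
        },
        {
            "type": BLOCK_FOR_HINT["bold_label"],
            "label": "Supporting question",
            "text": "<narrower question for this lesson>",
        },
        {"type": BLOCK_FOR_HINT["list"], "items": ["<first point>", "<second point>"]},
    ],
}

print(json.dumps(section, indent=2))
```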

**For all lessons.** Include at least one visual scaffold that appears concretely on the student
page: the `source_card` excerpts themselves, a `fill_table` evidence organizer, or a timeline.
Register it in `shared` and pull it via `from_shared` so the same scaffold appears in the lesson
plan with the teacher-facing rationale beside it.
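
One way the register-once, pull-twice pattern could look, as a sketch. The key names
`evidence_organizer` and `evidence_organizer_rationale`, the column headers, and the `pull`
helper are hypothetical.

```python
# Hypothetical keys and headers; the scaffold is defined exactly once.
shared = {
    "evidence_organizer": {
        "type": "fill_table",
        "headers": ["Source", "What it says", "How it answers the question"],
        "blank_rows": 2,
    },
    "evidence_organizer_rationale": "One row per source keeps each claim tied to a citation.",
}


def pull(key):
    """Hypothetical helper: reference a shared entry instead of copying it."""
    return {"type": "from_shared", "key": key}


# Students see the organizer only; the teacher sees it with its rationale beside it.
student_blocks = [pull("evidence_organizer")]
lesson_plan_blocks = [pull("evidence_organizer"), pull("evidence_organizer_rationale")]
```

Because both documents reference the same key, an edit to the organizer cannot leave the two
copies out of sync.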

Keep the overall timing and each section's timing realistic; do not overload the lesson.

---

### Section structure — teaching order

1. **At a glance**: grade band; time; the standard verbatim in a `special` callout (the ONE
   verbatim quote; everywhere else standards go by code + short gist); a one-line lesson arc
   naming the phases with their minutes (e.g. "Hook 5 -> source work 20 -> discussion 15 ->
   exit 10") so the shape of the lesson is visible before any detail; the lesson's C3 inquiry
   focus in plain words (e.g. "C3: evaluating sources and using evidence"); materials, with
   each item named plainly.
2. **Compelling & supporting questions**: the unit-level question, and the narrower question
   this single lesson investigates (one of the 3–5 that would make up the full unit).
3. **Lesson goals & background for the teacher**: 1–2 SWBATs; assumed prior knowledge, stated
   specifically; 2–3 anticipated challenges for this topic and source set (*what students do* /
   *why it happens* / *teacher move*); key vocabulary (4–6 terms, defined at grade level, each
   introduced at the moment the lesson needs it). The background content itself lives inside
   the lesson sequence, in the phase that delivers it.
4. **Source set (2 sources)**: sources are real, high-quality, and specifically cited
   (title, author, date, archive). If you have web search, confirm each source before using it.
   - For a public-domain text source (pre-1929, government documents), reproduce an excerpt as
     a `source_card`, sized to the analysis the questions ask of it. Register each reproduced
     source in `shared` under its own key.
   - Do not reproduce an image, photograph, political cartoon, or copyrighted text; name it
     (title, citation, where to find it) in Materials and in the phase that uses it.
   - For each source, give the card itself plus ONE sentence on why this source, as a labeled
     line.
   - The card's citation says where the text lives: the full URL when you verified this session
     that it resolves; otherwise the archive and collection by name, nothing more. The same rule
     covers call numbers and catalog IDs, which appear only when verified.
   - Leave out procurement details, search tips, and alternate locations; they don't help a
     teacher mid-prep.
   - Close the section with one sentence on the pairing: the tension or contrast the two
     sources create.
5. **Lesson sequence**: phases in teaching order, minutes summing exactly to the period:
   background knowledge (this phase carries its content inline as the short labeled chunks
   the teacher actually says, a half page at most, never an essay) → source work with
   **2–3 guided analysis questions** (scaffolded: observe → source or contextualize →
   corroborate and connect to the supporting question) → discussion → exit ticket.
6. **Exit ticket**: students answer the supporting question with evidence from the sources.
   Size it to the minutes remaining in the period: a claim plus one or two pieces of cited
   evidence, per the grade band below, never a take-home essay. Include 2–3 success-criteria
   bullets.
7. **If you adapt this lesson**: the 2–3 parts the lesson depends on, each named as the part
   itself (a noun phrase) with a one-sentence reason grounded in the standard. One of them is
   the lesson's central organizer or source-work structure.
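
The mechanical rules in items 1, 4, and 5 can be sketched as two small checks: minutes must sum
to the period, and only pre-1929 or government text becomes a `source_card`. Both function names
are hypothetical, and the 50-minute period is assumed from the total of the example arc.

```python
def lesson_arc(phases, period_minutes):
    """Hypothetical helper: build the one-line arc, rejecting plans that miss the period."""
    total = sum(minutes for _, minutes in phases)
    if total != period_minutes:
        raise ValueError(f"phases total {total} min, period is {period_minutes} min")
    return " -> ".join(f"{name} {minutes}" for name, minutes in phases)


def can_reproduce(is_text, year, is_government):
    """Hypothetical helper: True only for pre-1929 or government text sources."""
    return is_text and (year < 1929 or is_government)


phases = [("Hook", 5), ("source work", 20), ("discussion", 15), ("exit", 10)]
arc = lesson_arc(phases, period_minutes=50)  # assumed 50-minute period
print(arc)  # Hook 5 -> source work 20 -> discussion 15 -> exit 10

# A political cartoon is cited rather than reproduced, whatever its date.
print(can_reproduce(is_text=False, year=1870, is_government=False))  # False
```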

## Grade-band guidance

Apply these adjustments throughout the lesson:

**K–2**
- Background knowledge delivered as read-aloud or class discussion, not independent reading
- Sources: photographs, illustrations, artifacts, oral histories — avoid dense text
- Analysis questions are discussed orally before writing
- Exit ticket: drawing + 1–2 dictated or written sentences; or a class discussion with teacher-recorded responses
- Vocabulary: 4 words max, defined with visuals or gestures

**3–5**
- Background knowledge can be a short informational text (Lexile 600–850) or teacher-led mini-lecture
- Sources: accessible primary sources with some scaffolding (sentence-level glosses on hard vocabulary); photographs and short documents work well
- Analysis questions answered in writing
- Exit ticket: 1 paragraph using the claim-evidence-reasoning structure
- Vocabulary: 5–6 words; students interact with words before source reading

**6–8**
- Background knowledge as assigned reading or lecture notes; students should be able to read and annotate independently
- Sources: more complex primary sources (letters, speeches, political cartoons, data); students expected to do basic sourcing independently
- Analysis questions answered in writing
- Exit ticket: short constructed response (1–2 paragraphs), evidence-based; may include a claim + two pieces of evidence
- Vocabulary: disciplinary terms emphasized (e.g., "corroborate," "perspective," "contextualize")

**9–12**
- Background knowledge delivered via complex texts; students expected to take notes and synthesize
- Sources: challenging primary and secondary sources; students source, contextualize, and corroborate independently
- Analysis questions push toward argument construction and acknowledgment of counterevidence
- Exit ticket: a claim with cited evidence and reasoning, acknowledging complexity — sized to the minutes remaining
- Vocabulary: discipline-specific and college-level terms assumed or quickly reviewed

## Writing lesson.json — social studies mapping

*Every path writes this content into `lesson.json` (5a). Beyond that, this section decides the
content and which page carries it, never the layout.*

When you reach Step 5 (Output) in SKILL.md, register social-studies content in `shared` and
compose `documents[]` like this:

- `shared.subject`: `"Social Studies"`.
- `shared.standard_code` / `shared.standard_text`: the C3 or state standard, verbatim
- `shared.supporting_question`: the supporting question (one sentence, student-facing).
- Each source as its own key (`shared.source_a`, `shared.source_b`): a `source_card` block
  (title, author, date, origin, **excerpt**). Reproduce a public-domain excerpt, sized to the
  analysis, when the source is pre-1929 or government text.
  - A source you cannot reproduce (an image, political cartoon, photograph, copyrighted text)
    is named in the lesson plan (title, citation, where to find it) and is not represented on
    the student page.
  - When an excerpt paraphrases or composites period language rather than quoting a specific
    document verbatim, set `origin` to `"adapted from <publication>, <year>"` so the card is
    honest about provenance, and cite the collection, not a page number. Page-precise citations
    ("p. 254") belong only on text quoted verbatim from that page, and every quotation is
    attributed to the document it actually comes from.
  - Register each *Why this source* line under a teacher-only key
    (`shared.source_a_rationale`, etc.) so it never renders on the student page. Keep it to one
    sentence; the citation already says where the text lives.
- Each guided analysis question as `shared.q1`..`q3` (2–3 questions): `{student: <question>}`. Every question names its target — "Source A", "Source B", or "both sources" — a student with two sources in hand can't act on "this source".
- `shared.exit_ticket`: `{student: <exit-ticket prompt>, teacher?: <collection note>}`.
  The three sort entries (standard labels, explicit criteria) are a `cards` block you place
  in the lesson plan after pulling the exit ticket (see `example_lesson.json`).
- `shared.vocabulary`, `shared.misconceptions`, `shared.look_fors` as in the
  `references/lesson-json.md` schema.
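
A partial sketch of the resulting `shared` object, with a check that every analysis question
names its target. The keys follow the list above and the card's `"type"` field follows
`references/lesson-json.md`; angle-bracket values are placeholders, and the question wording and
the `source_card` helper are illustrative.

```python
def source_card(title, author, date, origin, excerpt):
    """Hypothetical helper that builds a source_card block."""
    return {"type": "source_card", "title": title, "author": author,
            "date": date, "origin": origin, "excerpt": excerpt}


# Placeholders only: real values come from the state standard and verified sources.
shared = {
    "subject": "Social Studies",
    "standard_code": "<state standard code>",
    "standard_text": "<state standard, verbatim>",
    "supporting_question": "<one student-facing sentence>",
    # Verbatim excerpt: origin names the archive and collection.
    "source_a": source_card("<title>", "<author>", "<date>",
                            "<archive>, <collection>", "<verbatim excerpt>"),
    "source_a_rationale": "<one sentence, teacher-only>",
    # Paraphrased excerpt: origin says so.
    "source_b": source_card("<title>", "<author>", "<date>",
                            "adapted from <publication>, <year>", "<adapted excerpt>"),
    "source_b_rationale": "<one sentence, teacher-only>",
    # Illustrative scaffold: observe, then source, then corroborate.
    "q1": {"student": "What details stand out in Source A?"},
    "q2": {"student": "Who wrote Source B, and for what audience?"},
    "q3": {"student": "What do both sources suggest about the supporting question?"},
    "exit_ticket": {"student": "<exit-ticket prompt>", "teacher": "<collection note>"},
}

# Collect any question that fails to name which source it is about.
TARGETS = ("Source A", "Source B", "both sources")
untargeted = [key for key in ("q1", "q2", "q3")
              if not any(target in shared[key]["student"] for target in TARGETS)]
print(untargeted)  # []
```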

**Documents to emit.** Social-studies inquiry lessons always have written analysis
questions, so **always include `id: "student_materials"`** alongside `lesson_plan` and
`observation_template`. When sources are registered, also include `id: "source_packet"`
(one `from_shared` per source, plus a one-line "Read these with the worksheet" note). The
student worksheet opens with "*See your Source Packet for Source A and Source B.*"
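
That rule can be sketched as follows. The document ids and the note text come from the paragraph
above; the `paragraph` block type and the `heading`, `blocks`, and `text` keys follow
`references/lesson-json.md`, and the function names are hypothetical.

```python
SOURCE_KEYS = ("source_a", "source_b")


def document_ids(shared):
    """Hypothetical helper: three fixed documents, plus the packet when sources exist."""
    ids = ["lesson_plan", "student_materials", "observation_template"]
    if any(key in shared for key in SOURCE_KEYS):
        ids.append("source_packet")
    return ids


def source_packet(shared):
    """Hypothetical helper: the one-line note, then one from_shared per registered source."""
    blocks = [{"type": "paragraph", "text": "Read these with the worksheet"}]
    blocks += [{"type": "from_shared", "key": key} for key in SOURCE_KEYS if key in shared]
    return {"id": "source_packet", "audience": "student",
            "eyebrow": "<eyebrow>", "title": "<title>",
            "sections": [{"heading": "Sources", "blocks": blocks}]}


shared = {"source_a": {}, "source_b": {}}  # card contents omitted for brevity
print(document_ids(shared))
```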

**Student page layout** (the `id: "student_materials"` document):

```
sections:
  "Supporting question"    callout(student-task) from_shared:supporting_question
  "Sources"                from_shared:source_a ; from_shared:source_b
  "Analyze the sources"    for each question k:
                             group[ {type: from_shared, key: qk, label: "k"},
                                    answer_box ]
                           page_break
  "Make your claim"        group[ from_shared:exit_ticket, answer_box ~180pt ]
```
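
One possible expansion of that layout into JSON-ready data, with a single `page_break` after
the last question. The block types come from the layout; the `heading`, `blocks`, `kind`, and
`height_pt` keys follow `references/lesson-json.md`, and both helper names are hypothetical.

```python
import json


def pull(key, **extra):
    """Hypothetical helper: a from_shared reference with optional fields such as label."""
    return {"type": "from_shared", "key": key, **extra}


def student_materials(question_count):
    """Hypothetical helper that builds the student_materials document."""
    # Group each question with its answer box.
    analyze = [
        {"type": "group", "blocks": [pull(f"q{k}", label=str(k)), {"type": "answer_box"}]}
        for k in range(1, question_count + 1)
    ]
    analyze.append({"type": "page_break"})  # once, after all questions
    return {
        "id": "student_materials",
        "audience": "student",
        "eyebrow": "<eyebrow>",
        "title": "<title>",
        "sections": [
            {"heading": "Supporting question", "blocks": [
                {"type": "callout", "kind": "student-task",
                 "label": "<label>", "text": "<student task>"},
                pull("supporting_question")]},
            {"heading": "Sources", "blocks": [pull("source_a"), pull("source_b")]},
            {"heading": "Analyze the sources", "blocks": analyze},
            {"heading": "Make your claim", "blocks": [
                {"type": "group", "blocks": [
                    pull("exit_ticket"), {"type": "answer_box", "height_pt": 180}]}]},
        ],
    }


doc = student_materials(question_count=3)
print(json.dumps(doc, indent=2))
```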

The Background-Knowledge Builder, source-pairing rationale, and *Why chosen / Where to find
it* live only in the `lesson_plan` document — pull them with their teacher-only keys there.

**Observation template layout**: as in `references/math.md`, with `fill_table` headers
`[Student, Evidence of thinking, Instructional move]`.

Alongside the documents, briefly note which source collection(s) likely hold the recommended
sources, and flag any coherence concern about assumed prior knowledge.

---

Copyright 2026 Anthropic, PBC · Copyright 2026 Learning Commons · SPDX-License-Identifier: Apache-2.0
