# Make the Claude Docs and the Design canvas

Use this when 5b found a **Design** type. One canvas per lesson holds the Design pages: US-Letter
pages the teacher edits in place in Claude and exports as a PDF to print.

`lesson.json` is the content. Everything in a document goes into its Doc or onto its pages, and
shared wording is used word for word. Its blocks say what a thing is, not how it looks. An answer
box, for example, just means room to write, so design each block in whatever way serves the page.

## Decide what each document becomes

Each `lesson.json` document becomes either a Claude Doc or Design pages on one Design canvas. Go by
what the document needs, not what it's called. Make it a Claude Doc when exact format and style
don't matter to its reader, such as notes, a prep sheet, or a plan an adult reads. Make it Design
pages as soon as element placement, spacing, font size or blank space matters, or it must print
exactly as laid out, such as a worksheet students write on or a sheet an adult fills in by hand. The
observation template is something the teacher writes on during class, so make it Design pages.
Without Claude Docs functionality, make every document Design pages. When uncertain, go with Design
pages.
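
The choice has three possible inputs (yes, no, not sure) and only one of them leads to a Doc. Here
is a minimal sketch of the rule; the function name and its parameters are hypothetical.

```python
# Hypothetical helper: the names are for illustration only.
def choose_output(layout_matters, docs_available=True):
    """Return "doc" or "design" for one document.

    layout_matters is True, False, or None when you are not sure.
    """
    if not docs_available:
        return "design"  # without Claude Docs, everything becomes Design pages
    # Only a clear "no" makes a Doc; True and None both fall to Design pages.
    return "doc" if layout_matters is False else "design"


print(choose_output(False))  # prep sheet: doc
print(choose_output(True))   # worksheet: design
print(choose_output(None))   # not sure: design
```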

## Create the canvas

Skip the canvas if no document became Design pages. Otherwise create it from the Design type with
just the lesson title; you write the artboards afterwards. The reply to that request gives you the
Design type's own instructions and the canvas link. From then on, follow those instructions for how
to write the
canvas's data and format each artboard. Reading and writing the canvas's data may need a second
tool; load it before deciding you can't write to it. If you can't create the canvas or can't write
to it, make every document a Word file with `rendering/docx.md` and don't mention a canvas.

If a design system is marked as the default, or the teacher names one, use it. Otherwise don't ask
about one.

## Give every printed page its own artboard

Give each document its own canvas page with a plain name, such as "Lesson plan", "Student materials"
or "Observation template". Keep all of a document's artboards on its page, and open the canvas on
the first document's page. That way, exporting one page's artboards gives exactly that document.

Every printed page is its own fixed US-Letter artboard, 816 × 1056, one artboard per sheet of paper,
laid out left to right in reading order. Name each one for its document and page number, like
`student_materials-p1`, `student_materials-p2`, and use the plain name as its title. Student pages
and the observation template are always fixed pages, never tall or flowing ones.
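
A sketch of the naming and left-to-right placement. The field names and the 80 px gap are
assumptions; the Design type's own instructions decide the real format.

```python
PAGE_W, PAGE_H = 816, 1056  # 8.5 x 11 inches at 96 px per inch
GAP = 80  # assumption: space between neighboring artboards


def plan_artboards(slug, title, page_count):
    """One fixed artboard per sheet of paper. Field names are hypothetical."""
    return [
        {
            "name": f"{slug}-p{n}",
            "title": title,
            "x": (n - 1) * (PAGE_W + GAP),  # reading order runs left to right
            "y": 0,
            "width": PAGE_W,
            "height": PAGE_H,
        }
        for n in range(1, page_count + 1)
    ]


boards = plan_artboards("student_materials", "Student materials", 2)
print([b["name"] for b in boards])  # ['student_materials-p1', 'student_materials-p2']
```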

Budget each page's height before you write it, so its elements add up to no more than the page
holds; anything rendered past a page's limits is cut off. Fill each page before starting the next:
a new page begins when the next task or section will not fit, or where `lesson.json` starts one. A
writing space or grid that is last on a page runs down to the bottom margin, with the extra height
going to the space someone writes in, never to a header.
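
One way to budget, sketched under stated assumptions: a half-inch margin, a 16 px gap between
blocks, and hypothetical block fields (`height`, `new_page`, `ends_in_writing`). Each block is a
whole task or section, so a prompt never parts from its writing space.

```python
PAGE_H = 1056
MARGIN = 48  # assumption: half-inch print margin
GAP = 16     # assumption: space between blocks
USABLE = PAGE_H - 2 * MARGIN  # 960 px


def paginate(blocks):
    """Fill each page in order. Block field names are hypothetical."""
    pages, current, used = [], [], 0
    for block in blocks:
        if block["height"] > USABLE:
            raise ValueError("block is taller than a page")
        need = block["height"] + (GAP if current else 0)
        if current and (block.get("new_page") or used + need > USABLE):
            pages.append(current)
            current, used, need = [], 0, block["height"]
        current.append(dict(block, extra=0))
        used += need
    if current:
        pages.append(current)
    for page in pages:
        spare = USABLE - sum(b["height"] for b in page) - GAP * (len(page) - 1)
        if page[-1].get("ends_in_writing"):
            page[-1]["extra"] = spare  # add this to the writing space, not the header
    return pages


pages = paginate([
    {"height": 100},
    {"height": 400, "ends_in_writing": True},
    {"height": 300, "ends_in_writing": True},
    {"height": 300, "ends_in_writing": True},
])
print([len(p) for p in pages])          # [3, 1]
print([p[-1]["extra"] for p in pages])  # [128, 660]
```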

Write the canvas's settings first: the full list of artboards in order, the canvas pages (one per
document, named for it) and which canvas page it opens on. Then write the artboards, one batch per
document, each on its document's canvas page.
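
A sketch of that order: settings once, then one batch per document. The keys here (`pages`,
`artboards`, `open_on`) are hypothetical stand-ins for whatever the Design type's instructions use.

```python
def plan_writes(documents):
    """documents: (slug, plain name, page count) tuples in lesson order."""
    batches = {
        name: [f"{slug}-p{n}" for n in range(1, count + 1)]
        for slug, name, count in documents
    }
    # Hypothetical keys: use the names the Design type's instructions give.
    settings = {
        "pages": list(batches),
        "artboards": [board for boards in batches.values() for board in boards],
        "open_on": documents[0][1],  # the first document's canvas page
    }
    return settings, batches


settings, batches = plan_writes([
    ("student_materials", "Student materials", 2),
    ("observation_template", "Observation template", 1),
])
print(settings["open_on"])  # Student materials
```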

## Design freely

These are real classroom handouts. Make them the way a gifted teacher with a designer's eye would:
warm, visual, generous, and instantly clear about what to do first. Use big, friendly type for young
readers. Color, illustration, picture cues and emoji are welcome. (The Design type's "never emoji"
rule is about icons in polished design work; picture cues on a child's page are fine, and they print
fine.) Put a home-language gloss beside key words when the teacher named a language. Give the rule
or big idea a place of honor. Leave open room to write. Vary the layout to fit the task, not the
other way round.

## Draw math figures with Python

Draw a figure that has to be exact (ticks on the lines, labels that don't collide, true size on
paper) with a short Python script you write and run each time, not by hand in HTML. Use matplotlib
if the sandbox has it (it lays out axes, ticks, labels and charts, and writes both formats:
`fig.savefig("figure.svg")`, `fig.savefig("figure.png")`); otherwise write plain SVG from the
standard library. Size the figure in inches (`figsize`, or 96 px per inch in SVG) so it prints at
true size, and put the `<svg>` element on the artboard. A Claude Doc takes an uploaded picture, not
pasted SVG (an uploaded SVG drops out of its Word and PDF exports), so save a PNG for a Doc. Draw a
figure once and reuse it wherever it appears.
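
A minimal sketch of both paths, drawing a polygon whose coordinates are in inches. The function
names and the 300 dpi PNG are assumptions.

```python
from pathlib import Path

PX_PER_INCH = 96


def polygon_svg(points, width, height):
    """Standard-library path. SVG's y axis points down, so flip it."""
    w, h = width * PX_PER_INCH, height * PX_PER_INCH
    coords = " ".join(
        f"{x * PX_PER_INCH:g},{(height - y) * PX_PER_INCH:g}" for x, y in points
    )
    return (
        f'<svg xmlns="http://www.w3.org/2000/svg" width="{w:g}" height="{h:g}" '
        f'viewBox="0 0 {w:g} {h:g}"><polygon points="{coords}" fill="none" '
        f'stroke="black" stroke-width="2"/></svg>'
    )


def draw_polygon(stem, points, width, height):
    """Hypothetical helper. Returns the names of the files it wrote."""
    try:
        import matplotlib
        matplotlib.use("Agg")  # render without a display
        import matplotlib.pyplot as plt
        from matplotlib.patches import Polygon
    except ImportError:
        Path(f"{stem}.svg").write_text(polygon_svg(points, width, height), encoding="utf-8")
        return [f"{stem}.svg"]
    fig = plt.figure(figsize=(width, height))
    ax = fig.add_axes([0, 0, 1, 1])  # axes fill the figure, so one unit is one inch
    ax.set_xlim(0, width)
    ax.set_ylim(0, height)
    ax.axis("off")
    ax.add_patch(Polygon(points, closed=True, fill=False, edgecolor="black", linewidth=1.5))
    fig.savefig(f"{stem}.svg")
    fig.savefig(f"{stem}.png", dpi=300)  # assumption: 300 dpi is sharp enough to print
    plt.close(fig)
    return [f"{stem}.svg", f"{stem}.png"]
```

`draw_polygon("figure", [(0.5, 0.5), (3.5, 0.5), (0.5, 2.5)], 4, 3)` draws a right triangle with
legs of 3 and 2 inches. The sketch leaves out `bbox_inches="tight"`, which crops the figure and
changes its size. The fallback writes only an SVG, so it does not cover a Doc.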

Figures worth drawing this way: coordinate planes (blank, or with a plotted line, points, or a
polygon and its reflected image), number lines (ticks, arrows, marked points, relabeled ticks), grid
or dot paper, bar and line charts (blank or filled in), fraction bars, clock faces (with or without
hands), labeled shapes (side labels, vertex letters, angle arcs, right-angle marks, a dashed height
or diagonal), circles (radius, diameter, chord), and angles (two rays, an arc, its measure).
Anything else is built from lines, polygons, circles, arcs, dots and text.
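
A clock face shows why a script beats hand placement: the hour hand moves half a degree per minute,
so at 3:30 it sits halfway between 3 and 4. This is a sketch in plain SVG; the function names,
sizes and hand lengths are assumptions.

```python
import math


def hand_angles(hour, minute):
    """Degrees clockwise from 12 for the hour and minute hands."""
    return 30 * (hour % 12) + 0.5 * minute, 6 * minute


def clock_svg(time=None, size=240):
    """time is (hour, minute), or None for a blank face. 240 px is 2.5 inches."""
    c = size / 2
    r = c - 8  # assumption: 8 px keeps the rim inside the box

    def at(radius, degrees):
        a = math.radians(degrees)
        return c + radius * math.sin(a), c - radius * math.cos(a)

    def line(r1, r2, degrees, width):
        (x1, y1), (x2, y2) = at(r1, degrees), at(r2, degrees)
        return (f'<line x1="{x1:.1f}" y1="{y1:.1f}" x2="{x2:.1f}" y2="{y2:.1f}" '
                f'stroke="black" stroke-width="{width}"/>')

    parts = [f'<circle cx="{c:g}" cy="{c:g}" r="{r:g}" fill="white" '
             f'stroke="black" stroke-width="2"/>']
    for m in range(60):  # minute ticks, longer at each hour
        parts.append(line(r - (10 if m % 5 == 0 else 5), r, 6 * m, 1))
    for n in range(1, 13):
        x, y = at(r * 0.76, 30 * n)
        parts.append(f'<text x="{x:.1f}" y="{y:.1f}" font-size="20" '
                     f'text-anchor="middle" dominant-baseline="central">{n}</text>')
    if time is not None:
        hour_angle, minute_angle = hand_angles(*time)
        parts.append(line(0, r * 0.45, hour_angle, 5))    # short, thick hour hand
        parts.append(line(0, r * 0.65, minute_angle, 3))  # long, thin minute hand
    return (f'<svg xmlns="http://www.w3.org/2000/svg" width="{size}" height="{size}" '
            f'viewBox="0 0 {size} {size}">{"".join(parts)}</svg>')


print(hand_angles(3, 30))  # (105.0, 180)
```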

Draw in black on white so it photocopies. Grid cells are square and at least a quarter inch (−8 to 8
needs about 4 inches), and a number line students mark runs most of the page's width. A figure
students plot or mark on is drawn blank.
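
The 4 inches comes from 16 cells at a quarter inch each, or 384 px before labels. A sketch of a
blank plane follows; the function name, the 36 px padding, and labeling every second line along the
outer edges are assumptions.

```python
PX_PER_INCH = 96


def plane_svg(lo, hi, cell_in=0.25, pad=36):
    """Blank coordinate plane with square cells. pad is an assumed label margin in px."""
    if cell_in < 0.25:
        raise ValueError("cells must be at least a quarter inch")
    cell = cell_in * PX_PER_INCH
    end = pad + (hi - lo) * cell  # right and bottom edge of the grid
    size = end + pad
    parts = []
    for n in range(lo, hi + 1):
        x = pad + (n - lo) * cell
        y = pad + (hi - n) * cell  # SVG's y axis points down
        width = 2 if n == 0 else 0.5  # the axes are heavier than the grid
        parts.append(f'<line x1="{x:g}" y1="{pad}" x2="{x:g}" y2="{end:g}" '
                     f'stroke="black" stroke-width="{width}"/>')
        parts.append(f'<line x1="{pad}" y1="{y:g}" x2="{end:g}" y2="{y:g}" '
                     f'stroke="black" stroke-width="{width}"/>')
        if n % 2 == 0:
            label = str(n).replace("-", "\u2212")  # a true minus sign
            parts.append(f'<text x="{x:g}" y="{end + 20:g}" font-size="14" '
                         f'text-anchor="middle">{label}</text>')
            parts.append(f'<text x="{pad - 8}" y="{y + 5:g}" font-size="14" '
                         f'text-anchor="end">{label}</text>')
    body = "".join(parts)
    return (f'<svg xmlns="http://www.w3.org/2000/svg" width="{size:g}" height="{size:g}" '
            f'viewBox="0 0 {size:g} {size:g}">{body}</svg>')


svg = plane_svg(-8, 8)  # 384 px of grid plus 36 px on each side: 456 px square
```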

## Keep them printable

The pages will be printed in black and white and often photocopied. Color may appear, but nothing
may depend on it. Every page's background must be plain white (#ffffff). Titles and table headers
are dark text (never white text on a filled bar, which photocopies as a black block). Keep a print
margin. Body text is at least 12 point, and a label on a writing space is the same size as the
question it answers.
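
At 96 px and 72 points to the inch, 12 point is 16 px on the artboard. A rough check of these rules
could look like this; the page structure and function name are hypothetical, and it catches only
pure white text.

```python
MIN_BODY_PX = 12 * 96 / 72  # 12 point is 16 px


def print_problems(page):
    """page uses hypothetical fields: background, and text items with label, px and color."""
    problems = []
    if page["background"].lower() != "#ffffff":
        problems.append("background is not plain white")
    for item in page["text"]:
        if item["px"] < MIN_BODY_PX:
            problems.append(f"{item['label']}: smaller than 12 point")
        if item["color"].lower() == "#ffffff":
            problems.append(f"{item['label']}: white text")
    return problems


page = {
    "background": "#FFFFFF",
    "text": [
        {"label": "title", "px": 28, "color": "#ffffff"},
        {"label": "prompt", "px": 14, "color": "#111111"},
    ],
}
print(print_problems(page))  # ['title: white text', 'prompt: smaller than 12 point']
```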

An answer space is white space under its prompt with nothing drawn around it: no border, however
faint, no rounded corners, no fill. Size it by grade: a 2nd grader's answer needs close to
three inches, a 10th grader's at least an inch and a half.
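
For grades in between, one option is a straight line between those two sizes. The interpolation and
the function names are assumptions, so treat the result as a starting height.

```python
def answer_height_px(grade):
    """Assumption: shrink linearly from 3 in (grade 2) to 1.5 in (grade 10). K is grade 0."""
    g = min(max(grade, 2), 10)  # hold the end sizes outside grades 2 to 10
    inches = 3 - 1.5 * (g - 2) / 8
    return round(inches * 96)


def answer_space(grade):
    """Only a height: no border, no rounded corners, no fill."""
    return f'<div style="height:{answer_height_px(grade)}px"></div>'


print(answer_space(6))  # <div style="height:216px"></div>
```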

A blank within a sentence is writing space for students, not a placeholder: make it as long as the
words that go there, about 2 inches for one word and the rest of the line for a phrase, longer for
younger students. Set a height on every row someone writes in: about an inch and a half for a
student's cell, up to two for the youngest, 1+ inches on the observation grid. A row left to size
itself around empty cells collapses to almost nothing. The observation grid starts a page of its own
and its rows share that page.
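
A sketch of how the rows can share that page. The 960 px of usable height (half-inch margins), the
title and header heights, and the function name are assumptions.

```python
def grid_row_height(rows, usable=960, title=64, header=40):
    """Split the height left under the title and header evenly. Defaults are assumed px."""
    height = (usable - title - header) // rows  # round down so the grid never overflows
    if height < 96:
        raise ValueError("rows would be shorter than an inch")
    return height


print(grid_row_height(6))  # 142
```

With these numbers, eight rows is the most that stay an inch tall.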

Handwriting lines go only under full-sentence answers: by default in K–5, and from grade 6 up where
`lesson.json` marks the answer box `ruled: true` or the teacher asks for them. Students do their
math work in open space, but a math task whose answer is a written response follows the regular
rules for handwriting lines. Space the lines evenly.
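
Both parts of the rule, sketched with hypothetical function names and an assumed 40 px spacing.
Whole-pixel offsets keep every gap the same.

```python
def needs_lines(grade, full_sentence, ruled=False, teacher_asked=False):
    """K is grade 0. Math work that is not a written response has full_sentence=False."""
    if not full_sentence:
        return False
    return grade <= 5 or ruled or teacher_asked


def line_offsets(height, spacing=40):
    """y positions in px, all inside the space. The 40 px default is an assumption."""
    return list(range(spacing, height, spacing))


print(needs_lines(3, full_sentence=True))  # True
print(needs_lines(8, full_sentence=True))  # False
print(line_offsets(216))                   # [40, 80, 120, 160, 200]
```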

A number line or other drawing keeps its end labels and marks inside its own box with room to spare,
since whatever touches the edge is cut off. Put Name and Date where students expect them.
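
To keep the ends clear, inset the first and last ticks rather than spreading them across the full
width. A sketch in plain SVG; the function name, the 720 px width (816 px less half-inch margins)
and the padding values are assumptions.

```python
def number_line_svg(lo, hi, width=720, height=80, pad=40, tip=12):
    """End ticks sit pad px from the edges and arrow tips sit tip px in. Defaults are assumed."""
    y = 30
    step = (width - 2 * pad) / (hi - lo)
    left, right = tip + 10, width - tip - 10  # where the arrowheads meet the line
    parts = [
        f'<line x1="{left}" y1="{y}" x2="{right}" y2="{y}" stroke="black" stroke-width="2"/>',
        f'<polygon points="{tip},{y} {left},{y - 5} {left},{y + 5}"/>',
        f'<polygon points="{width - tip},{y} {right},{y - 5} {right},{y + 5}"/>',
    ]
    for n in range(lo, hi + 1):
        x = pad + (n - lo) * step
        label = str(n).replace("-", "\u2212")  # a true minus sign
        parts.append(f'<line x1="{x:g}" y1="{y - 8}" x2="{x:g}" y2="{y + 8}" stroke="black"/>')
        parts.append(f'<text x="{x:g}" y="{y + 30}" font-size="16" '
                     f'text-anchor="middle">{label}</text>')
    body = "".join(parts)
    return (f'<svg xmlns="http://www.w3.org/2000/svg" width="{width}" height="{height}" '
            f'viewBox="0 0 {width} {height}">{body}</svg>')


svg = number_line_svg(0, 10)  # ticks run from x = 40 to x = 680, 64 px apart
```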

Tiers, translations or an extra printable go on their own page of the same canvas as another series
of artboards.

Draw cut-outs at true size.

Put nothing on a page that only works on a screen.

A graphic the teacher projects goes on its own Design canvas page, "Teacher figures", instead.

## Write the Claude Docs

Claude Docs' own instructions tell you how to create and edit a Doc. Make a Doc for each document
that became one, lesson plan first, titled with the lesson and the document's name. Put everything
from that document in `lesson.json` into the Doc, in the same order. For example, a phase heading
keeps its minutes. A `number_line` goes into the Doc as a picture, the way Claude Docs'
instructions say. Read the first Doc back before writing the rest. If a Doc can't be created, make
that document Design pages instead and don't mention Docs to the teacher.

A `callout` is something the teacher has to find at a glance in the middle of a lesson, so in a Doc
it stands apart from the script around it: a block of its own (a quote block or a one-cell table)
with its label in bold on the first line.

## Check before you hand it over

Read the Docs and artboards back and compare them with `lesson.json`. The student pages should set
the same tasks as the plan: the same number of tasks, with the same numbers, reading level and level
of thinking. Everything a student page uses should be named in the plan's materials list and in the
phase that uses it. The exit ticket should read the same everywhere it appears. A figure or number
line the plan talks about should be there to see, in the Doc or on the Teacher figures page. Nothing
students read or use belongs on a page unless it's in `lesson.json`, decoration aside. If you added
something while designing, put it in `lesson.json` and the plan first. Fix any mismatch.
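
Some of these checks are mechanical. A sketch, assuming you have gathered the text into two
hypothetical dictionaries (these keys are not `lesson.json` fields); reading level and level of
thinking still need your own reading.

```python
import re


def numbers(text):
    return re.findall(r"\d+(?:\.\d+)?", text)


def mismatches(plan, pages):
    """Hypothetical keys: tasks, materials and exit_tickets, each a list of strings."""
    problems = []
    if len(plan["tasks"]) != len(pages["tasks"]):
        problems.append("task count differs")
    for i, (a, b) in enumerate(zip(plan["tasks"], pages["tasks"]), start=1):
        if numbers(a) != numbers(b):
            problems.append(f"task {i}: numbers differ")
    for item in sorted(set(pages["materials"]) - set(plan["materials"])):
        problems.append(f"not in the materials list: {item}")
    # Collapse whitespace so that line wrapping does not count as a difference.
    tickets = {" ".join(t.split()) for t in plan["exit_tickets"] + pages["exit_tickets"]}
    if len(tickets) > 1:
        problems.append("exit ticket wording differs")
    return problems


plan = {"tasks": ["Add 12 and 30."], "materials": ["pencil"], "exit_tickets": ["Show 7 + 5."]}
pages = {"tasks": ["Add 12 and 3."], "materials": ["pencil", "ruler"],
         "exit_tickets": ["Show\n7 + 5."]}
print(mismatches(plan, pages))  # ['task 1: numbers differ', 'not in the materials list: ruler']
```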

## Tell the teacher

Say in plain words what you made and where, with the links. Tell them they can print after exporting
to PDF. Ask them for any changes they want to make. Don't talk about tools or formats.

## Revise later

Change `lesson.json` first (5d). In a Claude Doc, edit just that part. If part of the Doc reads
differently from what you wrote, a person changed it; leave it alone unless it's the part you were
asked to change. On the canvas, read each affected artboard and keep the teacher's edits. Change
only what was asked and rewrite only those artboards; never recreate the canvas.
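
A sketch of that decision per part, assuming you kept a copy of what you last wrote. The function
name, part names and action labels are hypothetical.

```python
def plan_revision(last_written, current, requested):
    """Map each part to an action. Dicts go from a hypothetical part name to its text."""
    actions = {}
    for part, text in current.items():
        if part not in requested:
            actions[part] = "leave"  # not asked about, whether or not a person changed it
        elif text != last_written.get(part):
            actions[part] = "edit, keeping the teacher's changes"
        else:
            actions[part] = "edit"
    return actions


actions = plan_revision(
    last_written={"warm-up": "Count by 2s.", "exit": "Show 7 + 5."},
    current={"warm-up": "Count by 5s.", "exit": "Show 7 + 5."},
    requested={"exit"},
)
print(actions)  # {'warm-up': 'leave', 'exit': 'edit'}
```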

---

Copyright 2026 Anthropic, PBC · Copyright 2026 Learning Commons · SPDX-License-Identifier: Apache-2.0
