# Word path — the documents as editable Word files

On this path every document is a Word file; no artifact or Claude Doc is made. The only format name
you use in your prose is "Word document", and you never link to or name the `.html` files that the
render command also writes.

## 1. `lesson.json` is already written (5a)

Before rendering, read the "Word path only" part of `references/lesson-json.md` (how the renderer
reads headings, labels, blocks, print-safety, and `theme`) and adjust `lesson.json` if needed. The
subject file's page-layout skeletons apply here as written.
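
An adjustment can leave a stray comma or an unclosed bracket in `lesson.json`, so a syntax check
before rendering may save a failed run. This is a minimal sketch, assuming `python3` is on the
`PATH`; `check_json` is a hypothetical helper name, not part of `scripts/`.

```bash
# check_json FILE (hypothetical helper): confirm FILE parses as JSON.
# Assumption: python3 is available. On a syntax error, json.tool prints the
# line and column to stderr and the function returns non-zero.
check_json() {
  python3 -m json.tool "$1" > /dev/null && echo "valid JSON: $1"
}
```

Run it as `check_json lesson.json`. It checks syntax only, not whether the headings, blocks, or
`theme` follow `references/lesson-json.md`.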

## 2. Render every Word document — one command, same turn

```bash
bash scripts/render_all.sh lesson.json "$OUTPUT_DIR"
```

This writes one editable `.docx` per `documents[]` entry, named by `id` (e.g.
`$OUTPUT_DIR/lesson_plan.docx`, `student_materials.docx`, `observation_template.docx`,
`source_packet.docx`), plus `.html` and `lesson.json` working files. Render straight into
`$OUTPUT_DIR` and leave everything the script writes in place: later revision turns re-render from
the working files, even though the teacher sees only the Word documents.

If the script errors, fix `lesson.json` (the cause is almost always malformed JSON) and rerun. Once
it finishes, list `$OUTPUT_DIR` and confirm every document has both its `.docx` and its `.html`; if
either is missing or tiny, rerun the script.

Present the Word documents to the teacher together, attaching the lesson plan last so it lands on
top (chat surfaces stack newest-first).

**Do not open, cat, head, or grep the renderer scripts** (everything in `scripts/`); their behavior
is fully specified here.
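
The "missing or tiny" check for the `.docx` files can be sketched as a small function that looks
only at the output folder and never reads `scripts/`. It picks 1024 bytes as the cutoff for "tiny";
`check_outputs` and `MIN_BYTES` are hypothetical names.

```bash
# check_outputs DIR ID... (hypothetical helper): print each missing or tiny
# .docx and return 1 if any were found, 0 otherwise.
# Files are named <id>.docx; "tiny" means smaller
# than MIN_BYTES (hypothetical setting, default 1024).
check_outputs() {
  local dir="$1" min_bytes="${MIN_BYTES:-1024}" rc=0 id file size
  shift
  for id in "$@"; do
    file="$dir/$id.docx"
    if [ ! -f "$file" ]; then
      echo "missing: $file"
      rc=1
      continue
    fi
    size=$(( $(wc -c < "$file") ))  # arithmetic expansion trims wc's padding
    if [ "$size" -lt "$min_bytes" ]; then
      echo "tiny: $file"
      rc=1
    fi
  done
  return "$rc"
}
```

Pass the `id` values from `documents[]`, for example
`check_outputs "$OUTPUT_DIR" lesson_plan student_materials`. Working from the ids rather than from a
directory listing means a document that produced no files at all is still reported. Confirm each
document's `.html` in the listing of `$OUTPUT_DIR`.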

## 3. Revisions

After 5d's edits to `lesson.json`, rerun the same command; every document re-renders instantly.
Never edit a generated document directly.
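
One way to confirm a revision refreshed everything is to wrap the render command and flag any
`.docx` the rerun did not rewrite, such as a file left behind after an `id` was renamed. This is a
sketch, assuming the script rewrites each `.docx` on every run so that its modification time
advances; `rerender` is a hypothetical helper name.

```bash
# rerender SRC DIR (hypothetical helper): rerun the render command, then print
# every .docx in DIR that is older than the start of this run.
# Assumption: each re-rendered .docx gets a fresh modification time.
rerender() {
  local src="$1" dir="$2" marker file rc=0
  marker=$(mktemp)  # empty file whose mtime marks the start of the run
  if ! bash scripts/render_all.sh "$src" "$dir"; then
    rm -f "$marker"
    return 1
  fi
  for file in "$dir"/*.docx; do
    [ -e "$file" ] || continue  # skip the literal pattern when nothing matches
    if [ "$file" -ot "$marker" ]; then
      echo "stale: $file"
      rc=1
    fi
  done
  rm -f "$marker"
  return "$rc"
}
```

Call it as `rerender lesson.json "$OUTPUT_DIR"`. It reports stale files without deleting them, so
nothing the script wrote is removed from `$OUTPUT_DIR`.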

---

Copyright 2026 Anthropic, PBC · Copyright 2026 Learning Commons · SPDX-License-Identifier: Apache-2.0
